In this lesson

By the end, you’ll be able to:
  • Read and interpret adoption signals your dashboard shows, and determine what each can and can’t tell you
  • Interpret each signal by asking how many members use Claude and how much they rely on it
  • Set the pace goal you’ll measure your rollout against

This is still the fifth of the five decisions, Visibility. You’ve set up the record of what happened. This lesson covers the other question visibility can help answer: Is the rollout meeting its objective? Your analytics (the dashboard, Analytics chat, and the Analytics API covered in Lesson 10) report what members actually do with Claude. You read those numbers against your rollout objective to see whether adoption is spreading across your groups or stalling in a few of them.

Breadth and depth measure adoption: breadth is how widely Claude usage is taking hold, and depth is how much members rely on it. They are leading indicators you can act on. They tell you Claude is being used, not what that use produced. To see what the usage is delivering, pair these signals with the outcomes of the work itself. A high count can come from one enthusiastic team, and a low one can come from a team that was never properly enabled. Read these signals as diagnostics rather than proofs: a low number tells you where to look, not what you’ll find.
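
One way to see why a raw count can mislead is to split it into breadth and depth. The symbols and figures here are illustrative assumptions, not dashboard definitions: N is the number of members with access, A is the number who were active, and C is their total chats.

$$
C = N \times \underbrace{\frac{A}{N}}_{\text{breadth}} \times \underbrace{\frac{C}{A}}_{\text{depth}}
$$

With N = 100, a total of C = 1,000 chats could be 100 × 0.10 × 100 (ten heavy users) or 100 × 0.80 × 12.5 (eighty moderate users). The total is identical, and the two rollouts are in very different places.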

The common signals, and how to read them

The dashboard shows more numbers than any one lesson could list, so this lesson focuses on the signals you’ll meet most often and how to interpret them. Each signal here is one of two kinds: breadth or depth. When a number is low, ask which kind it is, then look where that kind of problem lives.

| Signal | What it tells you | When it’s low, look at |
|---|---|---|
| Active members, by group (breadth) | Whether adoption is spread across your groups or concentrated in one | Access and awareness: does that group have Claude, and has it been properly enabled? |
| Members returning week over week (breadth) | Whether members come back or try Claude once and stop | Onboarding and expectations: what did the first session promise? |
| Chats per active member (depth) | How much each active member relies on Claude | Fit: do this group’s surfaces and connectors match their workflows? |
| Skills and/or projects in use (depth) | Whether work is compounding into workflows others reuse | Your governance posture: is it letting transformative work spread? |
| Connector use (depth) | Which of your tools matter and how much Claude acts inside them | Your connector scope from Lesson 7: does it allow connectors to create value in members’ workflows? |
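
The first three signals in the table can be sketched as simple ratios. This is a minimal sketch, assuming you have a roster per group and weekly chat counts per member. The data shape, names, numbers, and formulas are hypothetical, and your dashboard may define "active" and "returning" differently.

```python
from collections import Counter

# Hypothetical data: members with access per group, and (member, week, chats) rows.
roster = {
    "Sales": {"ana", "ben", "cy", "dee"},
    "Ops": {"eli", "fay", "gus", "hal"},
}
activity = [
    ("ana", 1, 6), ("ben", 1, 2), ("cy", 1, 4), ("eli", 1, 3),
    ("ana", 2, 8), ("ben", 2, 4), ("eli", 2, 9),
]


def chats_in_week(members, rows, week):
    """Total chats per member of the group in one week (active members only)."""
    totals = Counter()
    for member, row_week, chats in rows:
        if row_week == week and member in members and chats > 0:
            totals[member] += chats
    return totals


def group_signals(members, rows, week):
    """Assumed definitions: 'active' means at least one chat that week."""
    now = chats_in_week(members, rows, week)
    before = chats_in_week(members, rows, week - 1)
    returned = now.keys() & before.keys()
    return {
        # Breadth: share of the group active this week.
        "active_share": len(now) / len(members),
        # Breadth: share of last week's active members who came back.
        "return_rate": len(returned) / len(before) if before else None,
        # Depth: average chats among active members only.
        "chats_per_active": sum(now.values()) / len(now) if now else None,
    }


week_two = {g: group_signals(m, activity, 2) for g, m in roster.items()}
for group, values in week_two.items():
    print(group, values)
```

In this made-up data, Ops has the lower active share (one of four) but the higher chats per active member (nine against six), so its low number is a breadth question rather than a depth one.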

For the group-by-group view this lesson relies on, use the group breakdowns from Lesson 10 (the Analytics API by group, or the spend CSV joined to your group mapping). None of these numbers is a target to manage; they’re diagnostics. Once you turn a diagnostic into a quota, members optimize for the number instead of the work.

To think a number through, take the shape it makes on the dashboard and trace it to every cause that could produce it (usually more than one). That shows you what the number can tell you, and what it can’t.

Pluto’s adoption read

Pluto’s pace goal: every unit returning weekly by quarter’s end, read monthly on active members by group. Four weeks in, Pluto’s dashboard shows most groups active and climbing, but Ops is flat, with about ten percent of its members active. That flat number is a breadth signal, so rather than assuming the rollout failed, Pluto looks at access and awareness and asks the Ops lead. The cause is simple: most Ops members are field staff who haven’t had their team enablement session yet because of competing priorities. They either don’t know Claude exists or haven’t been trained to use it. In a case like this, the fix is usually enablement, not a settings change: a replay of the company workshop or a targeted session. The same count would have meant the opposite for a team whose members had tried Claude and stopped coming back.
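
To make that contrast concrete, here is a minimal sketch that splits a group’s inactive members into those who never started and those who lapsed. It assumes you can tell who has ever been active. The function, the two teams, and the majority rule are hypothetical, and the result only suggests which question to ask the unit lead first.

```python
def read_flat_group(members, active_now, ever_active):
    """Split inactive members by history and suggest where to look first."""
    inactive = members - active_now
    never_started = inactive - ever_active
    lapsed = inactive & ever_active
    # Assumed rule of thumb: the larger of the two sets picks the first question.
    if len(never_started) >= len(lapsed):
        look_at = "access and awareness"
    else:
        look_at = "onboarding and expectations"
    return {
        "active_share": len(active_now & members) / len(members),
        "never_started": len(never_started),
        "lapsed": len(lapsed),
        "look_at": look_at,
    }


# Hypothetical teams of ten, each with one member active now.
team = set(range(10))
not_enabled = read_flat_group(team, active_now={0}, ever_active={0, 1})
drifted_away = read_flat_group(team, active_now={0}, ever_active=set(range(9)))

print(not_enabled["active_share"], not_enabled["look_at"])    # 0.1 access and awareness
print(drifted_away["active_share"], drifted_away["look_at"])  # 0.1 onboarding and expectations
```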

Set up resources

The signals in this lesson live in three distinct locations; these articles cover reading each.

Lesson activity

In Lesson 1 you wrote your rollout objective, which included what success looks like and any constraints. You may not be able to measure adoption yet if your members haven’t been given access to Claude, but this is the moment to decide what you’ll measure.

  • Set the pace goal that will tell you, month by month, whether you’re on the way there: which groups should be active by when, and what breadth and depth would count as on track versus behind.
  • Make the pace goal concrete against a signal you’ll actually be able to read. “Every granted group returning weekly within eight weeks” is a pace; “good adoption soon” is a wish.
  • Choose one group you’d most expect to lag, and decide now what a flat number there would prompt you to do first.
  • Finalize these checkpoints with your stakeholders rather than alone, since unit leaders own what their teams can absorb, and treat this as the draft you bring them.
  • Once members are in and the dashboard has signal, come back and read it against this goal.
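
A quick test of whether a pace goal is concrete: could you write it as a check? This sketch assumes two checkpoints on the share of a group returning weekly. The weeks, thresholds, group names, readings, and first move are hypothetical placeholders for what you agree on with your stakeholders, not recommended values.

```python
# Hypothetical pace goal: week -> minimum share of the group returning weekly.
PACE = {4: 0.30, 8: 0.60}

# Hypothetical first move, decided in advance for the group expected to lag.
FIRST_MOVE = {"Ops": "ask the unit lead whether enablement has happened"}


def pace_status(week, share, pace=PACE):
    """Compare a reading with the most recent checkpoint that has come due."""
    due = [checkpoint for checkpoint in pace if checkpoint <= week]
    if share is None or not due:
        return "no read yet"
    return "on track" if share >= pace[max(due)] else "behind"


# Made-up week-four readings; None means the group has no signal yet.
readings = {"Sales": 0.45, "Ops": 0.10, "Legal": None}
report = {group: pace_status(4, share) for group, share in readings.items()}

for group, status in report.items():
    move = FIRST_MOVE.get(group) if status == "behind" else None
    print(group, status, move or "")
```

A "behind" result here prompts a conversation rather than a quota, which is why it maps to a first question instead of a penalty.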

→ Record this in the work-along companion, section Lesson 12.

Downloads

  • Work-along companion (Word)

    The editable Word version of the rollout plan you fill in lesson by lesson.

  • Work-along companion (PDF)

    The same rollout plan as a fillable PDF.

What’s next

The next module, Your rollout, pulls your five decisions together on one map: your five answers in a single table beside Pluto’s, the way one decision cascades into the others, and the four settings worth confirming in one place before you go live.