Claude Academy
Quiz 1 of 1 · Deploying Claude Enterprise with confidence: The five decisions that shape your rollout
Course quiz
Quiz · 10 min
The plan
  Five decisions and the frame
  Owners and intake
  Prerequisites
Structure & Identity
  One organization or many
  Your groups
Access
  Surfaces each group gets
  Connectors
Governance
  Governing customizations
Spend
  Spend caps
  Managing spend
Visibility
  Visibility: what you can measure
  Adoption signals
Your rollout
  How the decisions connect
  When a new product arrives
Course quiz
Completion badge