This is still the second of the five decisions, Access. You’ve decided which product surfaces and capabilities your groups can access; now you decide which tools and data sources Claude can reach.
What a connector is
A connector gives Claude access to another application (your drive, your wiki, your ticket tracker) so members can bring their live work context into a conversation instead of pasting or uploading it in. That reach is the value and the risk at once, so connector access is controlled at three separate gates. It is also what can drive early adoption: a team that connects a tool early has live context to work with from day one, so enabling a first connector for a group is one of the higher-leverage moves in a rollout.
The three gates
Three gates stand between any connector and a member using it, and all three must be open before Claude can access the connector’s data.
| Gate | What it controls | Set by | If it’s closed |
|---|---|---|---|
| Organization gate | Whether the connector is available in your organization at all | An Owner or Primary Owner | Nobody sees the connector, regardless of role |
| Role gate | Whether a group’s role includes the connector | An Owner or Primary Owner | Some groups have the connector; this member’s group doesn’t |
| Member gate | Whether this member has connected their own account, authorizing Claude to act as them | The member | The connector is granted, but not usable until this member connects their account |
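The table can be read as three checks applied in order, where the first closed gate decides what the member experiences. Here is a minimal sketch of that logic. The `Gates` class, the `outcome` function, and the message strings are hypothetical names for illustration, not a product API.

```python
from dataclasses import dataclass


@dataclass(frozen=True)
class Gates:
    """Hypothetical model of the gates for one member and one connector."""

    organization: bool  # an Owner or Primary Owner added the connector
    role: bool          # the role of the member's group includes it
    member: bool        # the member connected their own account


def outcome(gates: Gates) -> str:
    """Return what the member experiences, based on the first closed gate."""
    if not gates.organization:
        return "not visible to anyone"
    if not gates.role:
        return "not granted to this group"
    if not gates.member:
        return "granted, waiting for the member to connect"
    return "usable"


# Both admin gates are open, but the member has not connected yet.
print(outcome(Gates(organization=True, role=True, member=False)))
```

The same order is a reasonable way to troubleshoot a “Claude can’t see my tracker” report: check the organization first, then the role, then the member’s own connection.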
What you control
Within your two gates you hold three controls:
- The connectors you add to your organization.
- Per-group scoping: which groups get each one.
- Where a connector offers it, the access depth: read-only or read-write. In the product, a connector’s write and delete tools are each set to Always allow, Needs approval, or Blocked, so blocking them holds it read-only.
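Because depth follows from the per-tool settings, one unblocked write or delete tool is enough to make a connector read-write. A small sketch of that rule follows; the three setting labels come from the product, while the tool names and the `depth` function are hypothetical.

```python
from enum import Enum


class ToolSetting(Enum):
    ALWAYS_ALLOW = "Always allow"
    NEEDS_APPROVAL = "Needs approval"
    BLOCKED = "Blocked"


def depth(write_and_delete_tools: dict[str, ToolSetting]) -> str:
    """Read-only only when every write and delete tool is blocked."""
    settings = write_and_delete_tools.values()
    if all(setting is ToolSetting.BLOCKED for setting in settings):
        return "read-only"
    return "read-write"


# Hypothetical tool names for a ticket tracker connector.
tracker = {
    "create_ticket": ToolSetting.NEEDS_APPROVAL,
    "delete_ticket": ToolSetting.BLOCKED,
}
print(depth(tracker))  # read-write: create_ticket is not blocked
```

In this reading, Needs approval still counts as write access: it adds a confirmation step but does not remove the ability to change the system.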
Through a connector, Claude inherits the member’s own permissions in the connected service: if a member can’t access a specific file, channel, or record in the source system, Claude can’t reach it through the connector either.
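Put another way, open gates never widen what a member can see; the source system’s permissions still apply on top. A minimal sketch, assuming a simplified per-record access list (the member names, file names, and `claude_can_read` helper are all hypothetical):

```python
# Hypothetical access list held by the source system, not by Claude:
# each record maps to the members allowed to open it.
SOURCE_ACCESS = {
    "roadmap.doc": {"ana", "ben"},
    "payroll.xlsx": {"ana"},
}


def claude_can_read(member: str, record: str, gates_open: bool) -> bool:
    """Require both open gates and the member's own access to the record."""
    return gates_open and member in SOURCE_ACCESS.get(record, set())


print(claude_can_read("ben", "roadmap.doc", gates_open=True))   # True
print(claude_can_read("ben", "payroll.xlsx", gates_open=True))  # False
```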
Claude Code’s network reach (the allowed domains your platform lead sets in its managed settings, covered in Lesson 6) poses the same question for the network: what can Claude reach? Raise it in the same conversation as the connector list.
Enterprise-managed authorization
By default, the third gate belongs to the member: they connect their own account, and you cannot do it for them. For most organizations that works, but it means you cannot guarantee a connector is actually live for the group you scoped it to.
Enterprise-managed authorization (EMA) closes that gap. Instead of each member connecting their own account, you provision access centrally through your organization’s identity provider (IdP): once a connector is enabled, everyone in scope gets it automatically on their first login, with permissions inherited from their existing IdP groups and roles. Offboarding runs through the IdP either way. EMA is available only for connectors whose provider has built support for it, so some connectors on your list will still go through the member gate. “Authorize MCP connectors for your entire organization” covers what EMA does, which connectors and identity providers support it, and how to set it up (MCP, the Model Context Protocol, is the open standard connectors are built on).
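The practical difference is who opens the third gate. The sketch below models both paths. The classes, fields, and connector names are hypothetical.

```python
from dataclasses import dataclass


@dataclass(frozen=True)
class Connector:
    name: str
    uses_ema: bool               # provider supports EMA and you set it up


@dataclass(frozen=True)
class Member:
    in_scope_for: frozenset[str]    # connectors this member is in scope for
    has_logged_in: bool
    self_connected: frozenset[str]  # connectors they authorized themselves


def member_gate_open(member: Member, connector: Connector) -> bool:
    if connector.uses_ema:
        # EMA path: everyone in scope gets it on their first login.
        in_scope = connector.name in member.in_scope_for
        return in_scope and member.has_logged_in
    # Default path: only the member can open this gate.
    return connector.name in member.self_connected


engineer = Member(frozenset({"wiki", "tracker"}), True, frozenset())
wiki = Connector("wiki", True)
tracker = Connector("tracker", False)

print(member_gate_open(engineer, wiki))     # True: provisioned via the IdP
print(member_gate_open(engineer, tracker))  # False: not connected yet
```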
Read and write access
Connector access comes in two levels, and they carry different amounts of risk. Read access, the lower-risk of the two, lets Claude see the system: fetch the doc, search the tracker, read the dashboard. Write access lets Claude change it: file the ticket, edit the page, create a new entry. With write access, Claude, acting as the member, can change or overwrite information in the connected application. (In Cowork, a member still confirms each write unless the Allow “Always allow” for connector tools setting is on.) That’s why write access should get a higher level of sign-off: consider having the data-risk owner you named in Lesson 2 approve write grants, so the risk is managed by the person who owns it.
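If you track grants in a table of your own, the sign-off rule is easy to check mechanically. One possible sketch, assuming a hypothetical `Grant` record with a `signed_off` flag that you maintain yourself (it is not a product setting):

```python
from dataclasses import dataclass


@dataclass(frozen=True)
class Grant:
    """Hypothetical row in your own connector plan."""

    group: str
    connector: str
    depth: str               # "read-only" or "read-write"
    signed_off: bool = False  # approved by the data-risk owner


def awaiting_sign_off(grants: list[Grant]) -> list[Grant]:
    """Return write grants the risk owner has not yet approved."""
    return [g for g in grants if g.depth == "read-write" and not g.signed_off]


# Illustrative rows only.
plan = [
    Grant("Support", "wiki", "read-only"),
    Grant("Support", "tracker", "read-write"),
    Grant("Engineering", "tracker", "read-write", signed_off=True),
]
for grant in awaiting_sign_off(plan):
    print(grant.group, grant.connector)  # Support tracker
```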
Connectors are the most visible change you will turn on: members notice the moment Claude can suddenly access data directly. Announce each connector as it is made available, and be clear about what does and doesn’t change for members: the connector is now available to them, but each member still chooses whether to turn it on. Route requests for new connectors through the access owner you named in Lesson 2.
Pluto’s connectors
Pluto added its drive and its wiki read-only for every group. It added the ticket tracker read-write for Engineering, whose workflow files tickets all day, with the risk owner’s sign-off on the write grant. Payments-eng (kept out of Engineering in Lesson 5) stays read-only, and any connector whose data sits outside its remit is left off that group entirely, in line with the tighter posture Payments & Trust takes throughout.
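Pluto’s setup can be sketched as a shared baseline plus per-group additions. The `connectors_for` helper is illustrative.

```python
# Every group gets the drive and the wiki, read-only.
BASELINE = {"drive": "read-only", "wiki": "read-only"}

# Per-group additions. Anything outside a group's remit is simply absent.
ADDITIONS = {
    "Engineering": {"ticket tracker": "read-write"},  # risk owner signed off
}


def connectors_for(group: str) -> dict[str, str]:
    """Merge the baseline with the group's additions (hypothetical helper)."""
    return {**BASELINE, **ADDITIONS.get(group, {})}


for group in ("Engineering", "Payments-eng"):
    print(group, connectors_for(group))
```

Laid out this way, the only read-write entry stands out, and that is the one the risk owner needs to see.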
1 · Your decision
Which connectors does each group get, and at what depth: read-only or read-write, per tool?
2 · The choices you can make
Connector access is ultimately a judgment call about risk: for each connector, ask which group’s work needs write access every week.
| The choice | When you’d choose it | What it means and the impact it has |
|---|---|---|
| Read-only, scoped to the groups whose work lives in that system | Most organizations land here unless the situation below applies. | Read access is immediately useful: fetch and search create real value on their own. This avoids the question of what Claude is allowed to change in your systems while your organization learns what members actually do with the reach. The common pattern is that write comes later, once a workflow has demonstrated the need and the risk owner has signed off. |
| Write, phased in with sign-off | A group’s workflow clearly needs Claude writing into the system (filing tickets, updating pages), and its risk owner is comfortable with it. | The group starts read-only like everyone else, then gets write once the need has shown itself and the risk owner has signed off. Claude can then change that system on members’ behalf, with the risk sitting with the owner who accepted it. |
3 · If you change this later
Connector settings are freely reversible: the connectors you’ve added, each group’s scoping, and read-only versus read-write can all be changed in your organization settings. Widening costs members nothing. Narrowing needs more care: revoking write access or removing a connector breaks the workflows members built on it. Announce any access change so members know what to expect.
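To spot the changes that can break workflows, compare the plan before and after and flag anything that loses depth. A minimal sketch, assuming plans keyed by (group, connector); the `narrowed` helper and the sample rows are hypothetical.

```python
# Higher rank means more access; None means the connector is not granted.
RANK = {None: 0, "read-only": 1, "read-write": 2}

Plan = dict[tuple[str, str], str]  # (group, connector) -> depth


def narrowed(before: Plan, after: Plan) -> list[tuple[str, str]]:
    """Return grants that were removed or downgraded."""
    return sorted(
        key for key, old in before.items() if RANK[after.get(key)] < RANK[old]
    )


# Illustrative plans: tracker downgraded, wiki removed, drive widened.
before = {
    ("Engineering", "tracker"): "read-write",
    ("Engineering", "wiki"): "read-only",
    ("Engineering", "drive"): "read-only",
}
after = {
    ("Engineering", "tracker"): "read-only",
    ("Engineering", "drive"): "read-write",
}
print(narrowed(before, after))
# [('Engineering', 'tracker'), ('Engineering', 'wiki')]
```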
Set up resources
When you’ve made the call, set up your organization’s connectors. The connectors you add and each group’s connector scoping live in Organization settings, alongside your groups and their role assignments. Where you use EMA, that is also where you set up the member gate centrally.
- Use connectors to extend Claude’s capabilities: what a connector is and does from the member side, which is the thing you are gating.
- Get started with custom connectors using remote MCP: how a custom connector is built and added, so you know what you are approving.
- Authorize MCP connectors for your entire organization: what enterprise-managed authorization does, which connectors and identity providers support it, and how to set it up.
- Enterprise-managed authorization (MCP documentation): the standard behind EMA.
- Configure the sandboxed Bash tool: Claude Code’s network reach, meaning the sandbox’s allowed domains in its managed settings, which your platform lead owns.
Lesson activity
Fill the connector table in your companion: connector, who gets it, and depth (read-only or read-write).
What to bring your risk owner: every row with write access, along with the workflow that needs it, the group that carries it, and the read-versus-write risk framing from the Read and write access section.
→ Record this in the work-along companion, section Lesson 7.
What’s next
The next module, Governance, turns inward to how freely members customize Claude itself: the skills they build, how those skills are shared, and the organization instructions that shape Claude for everyone, along with the governance posture that covers all three.