In this lesson

By the end, you’ll be able to:
  • Name the five decisions of a Claude Enterprise rollout
  • Write your rollout objective: what success looks like, and any constraints
  • Start your work-along companion, the decision record that becomes your rollout plan

If you’re here, you’re leading or assisting with the rollout of Claude Enterprise at your company. This course is written for that person: the admin, specifically the Owner, since the five decisions ahead are organization-wide settings that require Owner-level access. Every “you” in these lessons assumes you are in that seat. The lessons walk you through the five decisions that form the foundation of every company’s Claude rollout, and you assemble your rollout plan as you go.

Rolling out Claude Enterprise across your company involves much more than putting a tool behind single sign-on. Done well, the rollout can transform how your teams work, and the decisions in this course help you shape it around your company’s own objectives.

One note on scope: this course focuses on judgment, not mechanics. For step-by-step setup, each lesson links out to help center articles. For questions about your own setup, ask your account advisor (the AI assistant in your organization settings), if your organization has it.

The five decisions

Every enterprise rollout answers the same five questions:

  • Structure & Identity (Lessons 4 and 5): How many organizations do you run, and which groups live inside them? Every other control scopes to the groups you define here.
  • Access (Lessons 6 and 7): Which surfaces (the places members use Claude) and connectors does each group get? That reach depends on the groups existing.
  • Governance (Lesson 8): Who can build and share customizations, and how freely? The answer depends on what access already reaches.
  • Spend (Lessons 9 and 10): Where do caps sit, and who owns the escalation? Caps attach to groups and get tuned once usage appears.
  • Visibility (Lessons 11 and 12): What can you measure, and how long is data kept? Visibility is how you measure the outcomes of the other four decisions.

Make these decisions in this order, because each one scopes the ones after it.
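
One way to see why the order matters is to write the dependencies down and check a proposed sequence against them. The sketch below is only an illustration: the dependency map is one reading of the five descriptions, treating Spend as dependent on Access is an assumption (usage only appears once members have access), and the names DEPENDS_ON and out_of_order are hypothetical.

```python
# Hypothetical map: each decision lists the decisions it relies on.
DEPENDS_ON = {
    "Structure & Identity": [],
    "Access": ["Structure & Identity"],  # reach depends on groups existing
    "Governance": ["Access"],  # depends on what access already reaches
    # Caps attach to groups; the Access link is an assumption (usage needs access).
    "Spend": ["Structure & Identity", "Access"],
    # Visibility measures the outcomes of the other four.
    "Visibility": ["Structure & Identity", "Access", "Governance", "Spend"],
}


def out_of_order(plan):
    """Return (decision, missing prerequisite) pairs for a proposed sequence."""
    decided = set()
    problems = []
    for decision in plan:
        for prerequisite in DEPENDS_ON[decision]:
            if prerequisite not in decided:
                problems.append((decision, prerequisite))
        decided.add(decision)
    return problems


course_order = ["Structure & Identity", "Access", "Governance", "Spend", "Visibility"]
spend_first = ["Spend", "Structure & Identity", "Access", "Governance", "Visibility"]

print(out_of_order(course_order))  # []
print(out_of_order(spend_first))
# [('Spend', 'Structure & Identity'), ('Spend', 'Access')]
```

Under these assumptions, setting caps first fails because there are no groups to attach them to and no usage to tune them against.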

Four settings that are hard to undo

Four settings require a bit of extra care to help your rollout go smoothly:

  • Domain claiming (Lesson 3): this setting brings the personal accounts on your email domain into your organization; once on, it can’t be reversed.
  • Organization topology (Lesson 4): this is how many organizations you run; merging or splitting them later means re-provisioning every affected member.
  • Group structure (Lesson 5): most of your controls attach to groups; changing a live mapping from an identity provider (IdP) group to a role shifts access for every member it covers.
  • Data retention (Lesson 11): you can change the retention period whenever you like, but conversations already deleted under a shorter window are gone for good.
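
Data retention is the subtle one, because the setting itself is easy to change while its effect is not. The minimal sketch below models that asymmetry. It is not how Claude Enterprise implements retention: the apply_retention helper, the dates, the 30-day and 365-day windows, and measuring age from a single date per conversation are all assumptions for illustration.

```python
from datetime import date, timedelta


def apply_retention(conversation_dates, today, retention_days):
    """Hypothetical helper: keep only conversations inside the retention window."""
    cutoff = today - timedelta(days=retention_days)
    return [day for day in conversation_dates if day >= cutoff]


# Hypothetical data: one older conversation and one recent one.
today = date(2025, 6, 30)
stored = [date(2025, 1, 15), date(2025, 6, 20)]

# A 30-day window deletes the January conversation.
stored = apply_retention(stored, today, 30)

# Widening the window afterward only filters what is still stored.
stored = apply_retention(stored, today, 365)

print(len(stored))  # 1
```

Had the 365-day window come first, both conversations would have been kept; applied second, it has nothing left to restore.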

The interactive widget below maps the five decisions and flags where these four settings live. You’ll review this map in Lesson 13, once all five decisions are made, to see what changing any one of them sets off.

[Interactive widget: map of the five decisions and the four hard-to-undo settings]

The frame you will use for every decision

Every lesson that sets a configuration decision (Lessons 4 to 11) follows the same three steps, under the same three headings, in this order:

1 · Your decision: what you are deciding, stated in a sentence or two.

2 · The choices you can make: the options in front of you, laid out plainly, and what points you toward one over another.

3 · If you change this later: what to consider before you reverse the decision, for you as the admin and for your members. Every decision carries this slot; where a change is cheap, it says so in a sentence.

Your rollout objective

Before you touch any settings, determine what your company is trying to achieve with Claude Enterprise. For many companies the answer is broad transformation: a new way of working, everywhere. For others the mandate is narrower, such as enabling a specific team, supporting a specific workflow, or meeting a commitment leadership has already made. Whatever the answer, the same five decisions apply. Your objective shapes how you make them.

A useful rollout objective has two halves. The first half is what success looks like. The second is any constraints particular to your company or its teams. Whatever the size of your company, identify a single company-wide ambition. Be specific: what does success look like, and how will you communicate that vision to your employees? Unit-level nuance enters later, through rollout phasing and the audiences you measure for, not through per-unit goals. You’ll start the course with this objective and add to it as you learn more.

Pluto: the example you will follow

Pluto is a fictional company that appears throughout the course to illustrate the decisions you’ll make as you deploy Claude Enterprise. Pluto runs five business units: Retail, B2B, Payments & Trust, Platform, and Ops. Payments & Trust operates under financial regulation. Because Pluto has both ordinary teams and a regulated one, you can see how regulatory constraints inform decision-making.

Pluto’s rollout objective is for each of its five business units to use Claude in daily work by the end of the quarter, measured as weekly active usage in each unit, without a single security escalation from Payments & Trust. The first half is the company-wide ambition, specific and tangible. The second is the constraint that must hold. When a choice would get Pluto to broad adoption faster but risks that escalation, Pluto takes the slower path. In every decision-focused lesson, you will learn the concept, see how Pluto applied it, and then apply it to your own company in the activity.
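
A good test of an objective is whether you could check it mechanically. Here is a minimal sketch of Pluto’s two halves as a single check. The objective_met function and its sample data are for illustration only.

```python
UNITS = ["Retail", "B2B", "Payments & Trust", "Platform", "Ops"]


def objective_met(usage, security_escalations):
    """Illustrative check of Pluto's rollout objective.

    usage maps each unit to whether it shows weekly active usage.
    """
    # First half, the ambition: every unit shows weekly active usage.
    ambition = all(usage[unit] for unit in UNITS)
    # Second half, the constraint: no escalations from Payments & Trust.
    constraint = security_escalations == 0
    return ambition and constraint


# Sample data for illustration only.
usage = {
    "Retail": True,
    "B2B": True,
    "Payments & Trust": True,
    "Platform": True,
    "Ops": True,
}

print(objective_met(usage, security_escalations=0))  # True
print(objective_met(usage, security_escalations=1))  # False
```

The two halves are joined with “and” rather than averaged, so strong adoption cannot offset an escalation. That is why the slower path wins when the two conflict.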

Your companion

The work-along companion is the document you fill in as you work through this course. It is a rollout plan with one section per lesson, grouped under the same five decisions: each lesson ends with you recording either your decision or the context you will take to its owner. It is a record you can walk your stakeholders through at kickoff, and the one you come back to as the rollout moves. Download the work-along companion now and fill it in as you go.

Lesson activity

Determine your company’s rollout objective now, including the company-wide ambition you’re after and the constraint that must hold on the way there. You’ll enter it in the intake questionnaire in the next lesson, and hold every one of the five decisions against it.

→ Record this in the work-along companion, section Lesson 1.

Downloads

  • Work-along companion (Word)

    The editable Word version of the rollout plan you fill in lesson by lesson.

  • Work-along companion (PDF)

    The same rollout plan as a fillable PDF.

What’s next

Before you make any of the five decisions, you need to know who owns each one. In the next lesson, you’ll name an owner for every decision and run the intake questionnaire that surfaces the calls you will bring to a stakeholder.