This is the third of the five decisions: Governance. You’ve decided what Claude can reach. Now you’ll learn about the customizations that change how Claude works, and how those changes can spread across your organization. Skills, shared setups, and the always-on guidance your organization gives Claude all sit here because they answer one question at different layers: how much of what one member sets up can reach others?
User customizations and organization instructions
This lesson focuses on three types of customizations. The sections below unpack each one, then take up the posture (your organization’s rule for who may create, share, and scale them) that governs how far they spread.
Skills and plugins
A skill is a folder of instructions, scripts, and resources that Claude loads when a task calls for it. In practice it packages a workflow so Claude runs it the same way every time: a first-pass contract reviewer your legal team runs against its own playbook, a summary formatter that writes in your voice, or an incident postmortem in your template. With a skill, Claude already knows your conventions, so nobody re-explains them in every conversation.
A plugin bundles skills with other components (connectors, sub-agents) so a whole toolkit installs at once. The same posture covers skills and plugins, so the rest of this lesson says “customizations” for the family. A plugin can’t give a member a connector or capability their groups don’t include; it works with what’s already there.
Projects
A project is a workspace with its own context and files, which persist for everyone working in it. Project sharing decides whether a project one member builds can be shared with others in your organization, and how widely. Turning “Public projects” off makes every public project private, so anyone who wasn’t added to one loses access. While it’s off, no one can make a new project public, though sharing with named people or groups continues. Sharing a project with a group is in beta, so the granularity you see may differ from another organization’s; the setting itself is the posture choice.
Organization instructions
Organization instructions are a block of guidance included in your members’ conversations with Claude on the surfaces that support it: your organization’s always-on context. Use them to give Claude standing facts and standing instructions: who your organization is and how it’s structured, the tone for customer-facing writing, or a rule for every session, such as citing the source document whenever Claude quotes internal material. Pluto’s version appears later in this lesson.
Why customizations need governance
Sharing customizations adds real value to how members work with Claude. A skill one member builds can codify a workflow a team already runs, so the workflow spreads in a form that is more uniform, and often faster and higher in quality. Members can also build workflows that didn’t exist before Claude and scale those across your organization.
The flip side is sprawl: left ungoverned, your organization could end up with dozens of near-duplicate skills, untested workflows spreading to teams that assume they were reviewed, or sensitive data exposed when someone shares a project organization-wide. Governance is how you keep the spread deliberate, and deciding who may make and scale customizations is the heart of it.
Governance comes down to three questions:
- What customizations are allowed to do when they run?
- Who can create them, and who can use them?
- How do they move from the member who built them to everyone else?
What customizations can do when they run
What a skill can do when it runs depends on capabilities: some skills run code, some search the web, some read files. A skill runs only when the capabilities it needs are on, so check the two together: the capability, and the skills your teams will rely on that need it. Every skill requires code execution: before members can use a skill at all, you turn on both the Cloud code execution and file creation setting (some consoles still show it as Code execution and file creation) and Skills in Organization settings. If a capability a skill depends on is switched off organization-wide, that skill (say, the research summarizer your finance team wants) won’t be available at all.
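One way to picture that check is as a short checklist. This is a minimal sketch, not how the product evaluates it: `OrgSettings`, `missing_for`, the capability names, and the idea that the research summarizer needs web search are all assumptions made for illustration.

```python
from dataclasses import dataclass, field


@dataclass
class OrgSettings:
    """Hypothetical stand-in for the toggles in Organization settings."""
    code_execution: bool  # Cloud code execution and file creation
    skills: bool          # Skills
    capabilities: set = field(default_factory=set)  # other capabilities that are on


def missing_for(skill_needs, org):
    """List every setting that must be turned on before the skill can run."""
    missing = []
    # These two are required for any skill, whatever it does.
    if not org.code_execution:
        missing.append("Cloud code execution and file creation")
    if not org.skills:
        missing.append("Skills")
    # Then add whatever this particular skill needs that is still off.
    missing.extend(sorted(set(skill_needs) - org.capabilities))
    return missing


# Assumption: the research summarizer depends on web search.
org = OrgSettings(code_execution=True, skills=True)
print(missing_for({"web search"}, org))  # ['web search']
```

An empty list means the skill can run. Here both baseline toggles are on, and the skill is still unavailable because one capability it needs is off.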
Who can create and use them
Whether members can create and use skills is an organization-wide setting, one of the handful that sit above your groups rather than attaching to one. Within that setting, a custom role’s Create skills capability decides who can build, and its sharing capabilities decide who can share. Distribution can attach to a group: a skill bundled into a plugin can be assigned to a specific group, so only that group sees it.
How they move to everyone else
How a skill spreads is governed by four separate distribution controls, which make up your posture:
- Owner provisioning: an Owner uploads a skill and it reaches every member’s skills list, enabled by default (members can toggle it off for themselves). Only Owners, and anyone whose role has Libraries set to “Can manage”, can add or remove these.
- Skill sharing (on by default unless your organization has set a skills preference): members share a skill, or a plugin they made, directly with specific colleagues, who can use it but not edit it.
- Share with groups (off by default): members share a skill or plugin with an entire group that has “Share resources with this group” on.
- Publishing (“Off”, “Requires review”, or “Open”): members submit a skill or plugin to the organization library, where it can reach the whole organization (at review, the approver chooses whether everyone or specific groups get it). With “Off”, members can’t submit, though Owners can still add skills for the whole organization directly. With “Requires review”, each submission and each later version waits for an Owner, or anyone whose role has Libraries set to “Can manage”, to approve it; no one can approve their own. With “Open”, submissions can publish without review. If no one in your organization has chosen a Publishing value, a default applies, and it isn’t the same for every organization, so check which one you have.
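Publishing has the most moving parts of the four controls, so it may help to see its rules written out. This is a rough model of the behavior described above, not the product’s API; `Person`, `submit`, `can_approve`, the status strings, and the people’s names are assumptions.

```python
from dataclasses import dataclass
from enum import Enum


class Publishing(Enum):
    OFF = "Off"
    REQUIRES_REVIEW = "Requires review"
    OPEN = "Open"


@dataclass(frozen=True)
class Person:
    """Hypothetical member record."""
    name: str
    is_owner: bool = False
    libraries_can_manage: bool = False  # role has Libraries set to "Can manage"


def submit(setting):
    """Status of one member submission; each later version is a new submission."""
    if setting is Publishing.OFF:
        return "not allowed"
    if setting is Publishing.REQUIRES_REVIEW:
        return "waiting for review"
    return "published"


def can_approve(reviewer, submitter):
    """Owners and library managers can approve, but never their own submission."""
    has_rights = reviewer.is_owner or reviewer.libraries_can_manage
    return has_rights and reviewer != submitter


# Hypothetical people.
owner = Person("Ana", is_owner=True)
librarian = Person("Ben", libraries_can_manage=True)

print(submit(Publishing.REQUIRES_REVIEW))  # waiting for review
print(can_approve(librarian, librarian))   # False
print(can_approve(owner, librarian))       # True
```

One practical consequence: if your reviewers also submit their own work, you need at least two people with approval rights.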
Pluto’s governance
Pluto runs a split posture. Members in most groups build freely and share within their group, and anything headed beyond the group goes through a named reviewer in that group. Payments & Trust runs tighter: nothing built there is shared at all until it’s approved (approve-first), a rule Pluto enforces through its reviewer and its policy. If you want the product to hold part of a rule like this, a custom role can also switch off skill sharing and project sharing for one group’s members. Pluto’s organization instructions name Pluto, its five business units, and its house style for customer-facing writing. They read: “You are assisting Pluto, a fintech with five business units: Retail, B2B, Payments & Trust, Platform, and Ops. Customer-facing writing is plain and short, in Pluto’s house style.”
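The split comes down to where the review gate sits. A minimal sketch of Pluto’s policy, where groups align with the org chart plus a cross-unit Engineering group and a dedicated payments-eng group, assuming that building something for your own use needs no review in any group; `needs_review` and the audience labels are hypothetical, and this models a policy rather than a product setting.

```python
# Groups where nothing is shared until it is approved.
APPROVE_FIRST_GROUPS = {"Payments & Trust", "payments-eng"}

# Hypothetical labels for how far a customization is headed.
AUDIENCES = ("self", "own group", "beyond group")


def needs_review(group, audience):
    """Return True if the group's named reviewer must approve before it spreads."""
    if audience not in AUDIENCES:
        raise ValueError(f"unknown audience: {audience}")
    if audience == "self":
        return False  # assumption: personal use is not sharing
    if group in APPROVE_FIRST_GROUPS:
        return True   # approve-first: the gate comes before any sharing
    return audience == "beyond group"  # other groups: the gate is at the group's edge


print(needs_review("Retail", "own group"))            # False
print(needs_review("Retail", "beyond group"))         # True
print(needs_review("Payments & Trust", "own group"))  # True
```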
1 · Your decision
Your customization posture: how freely do members create and share skills, plugins, and projects, and does one posture cover the whole organization?
2 · The choices you can make
No single posture fits most companies; yours should track how your company already handles the tools its own people build. Three postures cover most cases:
| The choice | When you’d choose it | What it means and the impact it has |
|---|---|---|
| Open build, reviewed spread | You want members to experiment and build freely, and you have a center of excellence (CoE) or champions group that can vet what spreads beyond the builder. | Anyone can build customizations for themselves, but promoting one to the whole organization goes through a review first. Members keep experimenting freely, and with Publishing set to Requires review, nothing a member submits reaches the organization library until a reviewer approves it. Settings: Skill sharing on, Publishing set to Requires review. |
| Centralized | A staffed central team already owns how the tools your people build get made and scaled, and you want Claude customizations to run through it. | A staffed team builds and vets everything; members install from what is published to the organization. Everything in use meets your standards; the trade is slower spread. Settings: Skill sharing off, Publishing set to Off; Owner provisioning only. |
| Fully open | A small or high-trust organization where members would sanity-check each other’s work anyway and formal review would only slow them down. | Anyone builds, shares, and installs; vetting is social rather than procedural. Nothing gates the spread. Settings: all sharing on, Publishing set to Open. |
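Because each posture is a small set of settings, you can compare what you have today with the posture you want. The sketch below reads the settings from the table, with two assumptions: “Owner provisioning only” means Share with groups is off, and “all sharing on” means it’s on. `POSTURES`, `changes_needed`, and the sample current values are hypothetical.

```python
# Target settings per posture. Settings a posture doesn't name are left out.
POSTURES = {
    "Open build, reviewed spread": {
        "Skill sharing": "on",
        "Publishing": "Requires review",
    },
    "Centralized": {
        "Skill sharing": "off",
        "Share with groups": "off",  # assumption: implied by Owner provisioning only
        "Publishing": "Off",
    },
    "Fully open": {
        "Skill sharing": "on",
        "Share with groups": "on",  # assumption: implied by all sharing on
        "Publishing": "Open",
    },
}


def changes_needed(current, posture):
    """Map each setting that differs to a (current value, target value) pair."""
    return {
        name: (current.get(name), target)
        for name, target in POSTURES[posture].items()
        if current.get(name) != target
    }


# Hypothetical values read from Organization settings.
current = {"Skill sharing": "on", "Share with groups": "off", "Publishing": "Open"}
print(changes_needed(current, "Open build, reviewed spread"))
# {'Publishing': ('Open', 'Requires review')}
```

Read your real values from Organization settings first, since the Publishing default isn’t the same for every organization.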
3 · If you change this later
Most posture settings are freely reversible: change one and it applies from that point, with no undo work. The two directions aren’t equal, though. Loosening is free: allow more building and sharing, and members gain room. Tightening is the direction to be deliberate about, and two settings behave in opposite ways. Turning off “Public projects” applies to what already exists: public projects become private, and they stay private if you turn the setting back on. A stricter Publishing setting does not: anything already published stays in the organization library until an Owner removes it, so review the skills in heavy use against the new rule and remove any that don’t meet it. Removing a skill from the library can’t be undone: it permanently deletes the skill and all of its versions for everyone, and people who have it turned on lose it right away.
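The contrast is easier to see side by side. This is a simplified model of the behavior described above; the `Org` class, its methods, and the project and skill names are assumptions for illustration, not product calls.

```python
from dataclasses import dataclass, field


@dataclass
class Org:
    """Hypothetical model of what tightening does to existing content."""
    public_projects_on: bool = True
    publishing: str = "Open"
    projects: dict = field(default_factory=dict)  # name -> "public" or "private"
    library: dict = field(default_factory=dict)   # skill name -> list of versions

    def set_public_projects(self, on):
        self.public_projects_on = on
        if not on:
            # Reaches existing projects; turning it back on does not undo this.
            self.projects = {name: "private" for name in self.projects}

    def set_publishing(self, value):
        # Changes the rule for new submissions; the library is left as it is.
        self.publishing = value

    def remove_skill(self, name):
        # Deletes the skill and all of its versions, with no way to restore them.
        del self.library[name]


# Hypothetical content.
org = Org(projects={"Launch plan": "public"}, library={"summarizer": ["v1", "v2"]})

org.set_public_projects(False)
org.set_public_projects(True)
org.set_publishing("Requires review")

print(org.projects)  # {'Launch plan': 'private'}
print(org.library)   # {'summarizer': ['v1', 'v2']}
```

The project stays private after the setting comes back on, while the published skill survives the stricter rule until someone removes it on purpose.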
Set up resources
When you’ve made the call, you’ll find the create-and-share settings, code execution, project sharing, and organization instructions in Organization settings.
- What are skills?: what a skill is and does from the member side, before you set the posture that governs them.
- Provision and manage skills for your organization: creating, enabling, and governing skills, including the organization-wide sharing and Publishing settings you set here.
- What are projects?: what a project is and holds, so you can decide how far it should share.
- Manage project visibility and sharing: the project-sharing settings that live in Organization settings.
- Control project sharing for your organization: what turning “Share projects” or “Public projects” off does, and how to set project sharing by role.
- Set organization instructions: where the instructions live, who can set them, and the character limit.
- Claude Enterprise consumption guide: the organization instructions section, on the standing guidance every conversation carries.
- Scaling workflows with Claude at your organization: what scaled sharing looks like in practice, from the Claude tutorial library.
Lesson activity
What to bring to your governance owner and your security lead: the posture you chose, who reviews customizations before they spread organization-wide and for which groups, and whether code execution stays on and for whom. If the posture isn’t yours alone to set, this is the brief for them.
Before you record a posture, check it against three questions you can already answer:
- Which of the three postures matches how your company handles the tools its own people build today, and does any regulated group need a tighter posture than the rest?
- If your posture has a review gate, who is the reviewer, and for which groups?
- What should your organization instructions say: the two or three lines every conversation should carry about who you are and the standards Claude should follow?
→ Record this in the work-along companion, section Lesson 8.
What’s next
Members can now build and share within the bounds you set. The next module, Spend, turns to what that activity costs: where spend caps sit across your organization, and who owns each one when a member reaches it.