In this lesson

By the end, you’ll be able to:
  • Review how your five decisions relate to your rollout objective
  • Predict how a change to one setting cascades across the other decisions
  • Turn your completed companion into the rollout plan you walk your stakeholders through at kickoff

By now, the decisions for your Claude Enterprise deployment should be close to concrete: each one is either made, or packaged and sitting with its owner. In this lesson you compare your decisions with Pluto’s, consider what changing any one of them would set off, and check how a regulated function’s answers hold together.

Your five answers

Pluto’s objective from Lesson 1 was to have every business unit using Claude in its daily work by the end of the quarter, measured as weekly active usage in each unit, without a single security escalation from Payments & Trust. The column on the right (“Tie to the objective”) explains how each of Pluto’s answers serves this objective.

Open your companion and review your entry for each decision as you go down the table. The table mirrors the companion’s decision record with Pluto’s answers filled in for comparison.

| Decision | Pluto’s answer | Tie to the objective |
| --- | --- | --- |
| 1 · Structure & Identity (Lessons 4 and 5) | One organization; groups aligned with the org chart, plus a cross-unit Engineering group; a dedicated payments-eng group | One organization keeps all five units in one rollout and one usage pool; the payments-eng group isolates the regulated function’s settings without a second organization. |
| 2 · Access (Lessons 6 and 7) | Claude chat and Claude Cowork for every group; Claude Code for Engineering and Platform first (payments-eng waited until visibility reporting was in place); connectors scoped per group, read-only for payments-eng | Chat and Cowork everywhere puts Claude in every unit’s daily work; holding Claude Code and write-access connectors back for payments-eng protects the no-escalation constraint without significantly impacting adoption. |
| 3 · Governance (Lesson 8) | Open build, reviewed spread for most groups; approve-first for Payments & Trust | Open building lets the four ordinary units spread what works; approve-first review keeps Payments & Trust’s customizations from becoming the escalation. |
| 4 · Spend (Lessons 9 and 10) | Organization ceiling; group caps sized to typical usage; per-member overrides for the handful of Platform engineers running well above the group, after the first usage review; a mid-range default model; monthly review of spend caps and requests | Spend caps sized to typical usage keep members working instead of paused, so adoption isn’t throttled; the monthly review moves the settings, not just the caps, when spend climbs. |
| 5 · Visibility (Lessons 11 and 12) | Compliance API into the existing security review; telemetry to the observability stack; organization-wide retention set to the shorter window Payments & Trust requires; adoption read group by group | The record is on before members are in, so a Payments & Trust question gets evidence instead of an escalation; group-by-group reads show whether every unit is on track by quarter’s end. |

Where your answer differs from Pluto’s, the difference should reflect something specific to your organization: trace it back to the rollout objective you wrote in Lesson 1. If you struggle to explain the decision in those terms, give it a second look before you share it with your stakeholders.

Predict a cascade

Structure comes first, the other decisions attach their settings to the groups it defines, and Visibility reads across all of them. Now that you know what each setting does, the decision map has a second use: predicting what changes downstream of a setting when you change it.

Add a group at Pluto, for instance, and it needs a surface grant (Lesson 6), a connector scope (Lesson 7), a cap (Lesson 9), and a dashboard filter (Lesson 12) before anyone in it goes live.
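
One way to make the prediction concrete is to treat the decision map as a small dependency graph and walk it breadth-first from the decision you changed. This is a minimal sketch that follows the course's order, where each decision scopes the ones after it (Structure feeds the other decisions, and Visibility reads across them). The names DOWNSTREAM, NEW_GROUP_NEEDS, cascade, and go_live_blockers are hypothetical and are not part of any Claude product or API.

```python
from collections import deque

# A simplified decision map. Each key lists the decisions
# that sit downstream of it.
DOWNSTREAM = {
    "structure": ["access", "governance", "spend", "visibility"],
    "access": ["governance", "spend", "visibility"],
    "governance": ["spend", "visibility"],
    "spend": ["visibility"],
    "visibility": [],
}

# What a new Pluto group needs before go-live, with the lesson covering each.
NEW_GROUP_NEEDS = {
    "surface grant": 6,
    "connector scope": 7,
    "cap": 9,
    "dashboard filter": 12,
}


def cascade(changed):
    """Hypothetical helper: decisions to revisit, nearest first."""
    seen, reached, queue = {changed}, [], deque([changed])
    while queue:
        for nxt in DOWNSTREAM[queue.popleft()]:
            if nxt not in seen:  # visit each decision only once
                seen.add(nxt)
                reached.append(nxt)
                queue.append(nxt)
    return reached


def go_live_blockers(configured):
    """Hypothetical helper: settings a new group still lacks."""
    return [need for need in NEW_GROUP_NEEDS if need not in configured]


print(cascade("structure"))  # ['access', 'governance', 'spend', 'visibility']
print(cascade("spend"))      # ['visibility']
print(go_live_blockers({"surface grant", "cap"}))
# ['connector scope', 'dashboard filter']
```

On this map, a Structure change reaches all four other decisions, while a Spend change reaches only Visibility.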

The interactive widget below runs one change through the decision map and shows what changes downstream, from where it starts to what it reaches.

Regulated functions: one posture, not five exceptions

If you have a regulated function, this section is the check that its five answers form one posture rather than five separate exceptions; Pluto’s Payments & Trust is the worked example.

  • Structure: its members sit in their own group, so the union rule gives them nothing broader than their own group’s role (Lesson 5).
  • Access: the same surfaces as their neighbors, with Claude Code held until visibility reporting is in place (Lesson 6), and connectors read-only (Lesson 7).
  • Governance: approve-first, while the rest of Pluto builds freely and shares within the group, with a reviewer for anything beyond it (Lesson 8).
  • Spend: a group cap sized like any other group’s, with every increase request getting a look before it’s approved (Lesson 9).
  • Visibility: its requirements are the reason Pluto’s organization-wide retention window is the shorter one, with the Compliance API on and a named reader in the security review (Lesson 11).

Re-read those entries in your companion as a set. The posture holds because it is one group handled through the ordinary system, with no special machinery. If your whole organization is regulated, that set is your baseline.
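
The Structure entry carries the rest of the posture, and a short sketch shows why. It assumes the union rule means a member receives the union of the grants of every group they belong to. The grant labels, the contents of the Engineering group’s grants (including write-access connectors), and the names GRANTS, effective_access, and broader_than_home are hypothetical illustrations, not real setting names.

```python
# Assumption: illustrative grant labels, not real product identifiers.
GRANTS = {
    # Same surfaces as neighbors, Claude Code held back, read-only connectors.
    "payments-eng": {"chat", "cowork", "connectors:read"},
    # Assumption: Engineering holds Claude Code and write-access connectors.
    "engineering": {"chat", "cowork", "code",
                    "connectors:read", "connectors:write"},
}


def effective_access(groups):
    """Assumed union rule: a member gets every grant from every group."""
    return set().union(*(GRANTS[group] for group in groups))


def broader_than_home(groups, home):
    """Hypothetical check: grants a member holds beyond the home group's."""
    return sorted(effective_access(groups) - GRANTS[home])


# Member of the regulated group only: nothing extra.
print(broader_than_home(["payments-eng"], "payments-eng"))  # []

# The same member also mapped into Engineering: the held-back grants appear.
print(broader_than_home(["payments-eng", "engineering"], "payments-eng"))
# ['code', 'connectors:write']
```

If the assumption matches your setup, a single extra group membership is enough to undo the Access answer, so the group mapping is worth checking member by member.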

Setup resources

If a decision needs a second look before the kickoff, start with the article behind the setting: every setting in this course has one, in one of these two collections.

Lesson activity

Three more steps turn your companion into the rollout plan you bring to your stakeholder kickoff.

  • Review the hard-to-undo settings: confirm that each of the four on your companion’s Lesson 13 checklist (domain claiming, how many organizations, the group mapping, retention) is either decided or on an owner’s desk with a decide-by date.
  • Close any open items: for each decision still open, write what is blocking it, what it takes to unblock, and a decide-by date. An owner’s name alone is not a plan; an open item with none of these is where a rollout stalls.
  • Sequence the plan: the companion lists the order (structure, then access, governance, spend, visibility on, then go-live by group); put an owner and a start date on each step.

→ Record this in the work-along companion, section Lesson 13.
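
If it helps to see the three activity steps as explicit checks, here is a minimal sketch. It assumes an open item needs an owner, a blocker, what it takes to unblock, and a decide-by date, and that start dates should not run backward through the sequence. The Decision class, its fields, the two functions, and the sample owner are hypothetical; the companion itself is a document, not a data format.

```python
from dataclasses import dataclass
from datetime import date
from typing import Optional

# The order the companion lists for the rollout plan.
SEQUENCE = ["structure", "access", "governance", "spend",
            "visibility on", "go-live by group"]


@dataclass
class Decision:
    """Hypothetical record for one companion entry."""
    name: str
    decided: bool = False
    owner: Optional[str] = None
    blocker: Optional[str] = None
    unblock_needs: Optional[str] = None
    decide_by: Optional[date] = None


def missing_fields(item):
    """Return what an open item still lacks; a decided item lacks nothing."""
    if item.decided:
        return []
    required = ("owner", "blocker", "unblock_needs", "decide_by")
    return [field for field in required if not getattr(item, field)]


def sequence_problems(plan):
    """Check a plan shaped as {step: (owner, start_date)}."""
    gaps = [f"{step}: needs an owner and a start date"
            for step in SEQUENCE if not all(plan.get(step, (None, None)))]
    if gaps:
        return gaps
    # Assumption: a step may share a start date with the previous step,
    # but may not start earlier.
    return [f"{later} starts before {earlier}"
            for earlier, later in zip(SEQUENCE, SEQUENCE[1:])
            if plan[later][1] < plan[earlier][1]]


# An owner's name alone is not a plan (the owner here is hypothetical).
print(missing_fields(Decision("retention", owner="security lead")))
# ['blocker', 'unblock_needs', 'decide_by']
```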

Downloads

  • Work-along companion (Word)

    The editable Word version of the rollout plan you fill in lesson by lesson.

  • Work-along companion (PDF)

    The same rollout plan as a fillable PDF.

What’s next

The final lesson covers what happens when a new surface arrives: which of your answers carry over as they are, and which decisions you’ll run again.