This is still the fourth of the five decisions, Spend. You’ve set the three cap levels; now you put them to use. Managing spend has three parts: how you’re billed, the settings that move spend before any cap is reached, and the review habit that tells you which setting or cap to change. The aim is that a cap-increase request becomes a prompt to look, not an automatic yes.
How you’re billed
Under a typical Enterprise agreement, you pay a per-member platform fee plus pooled consumption measured in tokens; your contract is the source of truth for your company’s terms. Tokens are the small chunks of text that Claude counts as it reads your input and writes its response. Longer prompts and longer conversations tend to cost more, and consumption varies by surface: agentic surfaces (Cowork and Claude Code, where Claude takes many steps on its own) do more behind the scenes than a single chat exchange, so they tend to consume more per task. If your contract is sales-assisted, that consumption bills monthly in arrears; if you’re on self-serve Enterprise, you prepay credits and usage pauses when they run out. See the help center to learn more about how Enterprise plans are billed, or Claude Academy to learn more about tokens and embeddings.
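A minimal sketch of the two billing shapes, to show how the same headcount can produce different bills. It covers consumption only and leaves out the per-member platform fee. The token rate is a made-up placeholder, and the function names are hypothetical; use your contract’s terms for real numbers.

```python
# Made-up placeholder price, in cents.
RATE_PER_MILLION_TOKENS = 500


def monthly_consumption(tokens_used: int) -> int:
    """Hypothetical arrears view: the month's consumption."""
    return tokens_used * RATE_PER_MILLION_TOKENS // 1_000_000


def run_on_prepaid(credits: int, task_costs: list[int]) -> tuple[int, bool]:
    """Hypothetical prepaid view: return (credits left, usage paused)."""
    for cost in task_costs:
        credits = max(credits - cost, 0)
        if credits == 0:  # usage pauses when credits run out
            return credits, True
    return credits, False


print(monthly_consumption(200_000_000))        # 100000 (light month)
print(monthly_consumption(600_000_000))        # 300000 (heavy month)
print(run_on_prepaid(1_000, [400, 400, 400]))  # (0, True)
```

In arrears, a heavy month shows up as a larger invoice; on prepaid credits, it shows up as paused work.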
What matters for this lesson: consumption, not just headcount, drives the bill, and the pool is organization-wide, so one group’s heavy month draws down what everyone shares. Whether a group can actually run the pool down depends on the caps you set (Lesson 9): none are mandatory, and any level left uncapped is simply unlimited.
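A rough sketch of that pooling effect, assuming a fixed-size pool (for example, a prepaid credit balance) and one optional cap per group. The group names, the amounts, and the helper `draw_from_pool` are hypothetical, and letting groups draw one after another is a simplification of usage that really happens in parallel.

```python
def draw_from_pool(
    pool: int, demand: dict[str, int], caps: dict[str, int]
) -> tuple[dict[str, int], int]:
    """Hypothetical helper: return (amount each group drew, pool remaining)."""
    drawn = {}
    for group, wanted in demand.items():  # ASSUMPTION: groups draw in order
        cap = caps.get(group)             # no entry means uncapped
        allowed = wanted if cap is None else min(wanted, cap)
        drawn[group] = min(allowed, pool)  # nobody can draw past an empty pool
        pool -= drawn[group]
    return drawn, pool


# ASSUMPTION: illustrative groups and amounts.
demand = {"engineering": 9_000, "support": 2_000, "sales": 1_000}

print(draw_from_pool(10_000, demand, caps={}))
# ({'engineering': 9000, 'support': 1000, 'sales': 0}, 0)
print(draw_from_pool(10_000, demand, caps={"engineering": 6_000}))
# ({'engineering': 6000, 'support': 2000, 'sales': 1000}, 1000)
```

In this toy case, the uncapped group’s heavy month is felt by the other two groups; one cap is enough to protect them.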
The settings that move spend
Spend caps set ceilings; these settings decide how fast your groups approach them.
- The model default and the effort level: Lesson 6 covered where these settings live; what matters here is their effect on spend. Most members never touch the model picker, so they run on the default. If that default is the most capable model at a high effort level, your most expensive configuration is also the one carrying most of your usage. Setting a mid-range model as the default (organization-wide, or per role, as Lesson 6 set up) and capping the effort level a role can use for its routine work moves more spend than most cap changes.
- Organization instructions as guidance at the point of use: your organization instructions reach members inside the conversation, at the moment cost is incurred, rather than in a document they’d have to find. A few instructions that can help with consumption: keep answers to the short version unless the member asks for more; work from the files the task needs rather than everything attached; reserve the highest effort for work that needs it. This is soft steering that can shape Claude’s output, not a hard limit.
- Customizations as a reuse lever: a skill loads only when a task calls for it, which is less token-intensive and more consistent than re-sharing the prompt every time. Projects offer something similar: their instructions and files persist for everyone the project is shared with, though that context is present in each project conversation rather than loaded on demand.
- Member agentic usage habits: with agentic work, a task started and left running keeps drawing from the pool even after its owner stops paying attention to it. In Cowork, for example, scheduled tasks keep consuming on their cadence whether or not anyone is watching. There’s no dedicated admin control for this today. The fix is a member habit: scope the task, point it at the files that matter, and regularly review your scheduled tasks and delete the ones you no longer need, the same way you’d stop compiling a recurring report nobody reads.
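A back-of-the-envelope sketch of three of these levers: the default model and effort level, on-demand versus always-present context, and unread scheduled tasks. Every multiplier, share, and name below is a hypothetical placeholder, and the sketch ignores details such as separate input and output pricing; it shows only the direction and rough scale of each lever.

```python
# ASSUMPTION: relative cost units, not real prices.
MODEL_COST = {"mid": 1, "top": 3}
EFFORT_COST = {"medium": 1, "high": 2}


def default_lever(tasks: int, pct_on_default: int, model: str, effort: str) -> int:
    """Cost when most tasks use the default and the rest opt in to top/high."""
    on_default = tasks * pct_on_default // 100
    opted_up = tasks - on_default
    default_cost = MODEL_COST[model] * EFFORT_COST[effort]
    top_cost = MODEL_COST["top"] * EFFORT_COST["high"]
    return on_default * default_cost + opted_up * top_cost


def context_tokens(chats: int, chats_needing_it: int, size: int, on_demand: bool) -> int:
    """On-demand context (a skill) versus context present in every chat (a project)."""
    return (chats_needing_it if on_demand else chats) * size


def unread_schedule_cost(tasks: list[tuple[str, int, int, bool]]) -> int:
    """Sum monthly cost of (name, runs, cost per run, has_reader) tasks nobody reads."""
    return sum(runs * cost for _, runs, cost, has_reader in tasks if not has_reader)


print(default_lever(1_000, 90, "top", "high"))          # 6000
print(default_lever(1_000, 90, "mid", "medium"))        # 1500
print(context_tokens(200, 50, 2_000, on_demand=False))  # 400000
print(context_tokens(200, 50, 2_000, on_demand=True))   # 100000
schedule = [("daily digest", 30, 4, False), ("weekly report", 4, 10, True)]
print(unread_schedule_cost(schedule))                   # 120
```

The default lever scales with the share of members who never change the picker, which is why it tends to outweigh a cap change.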
Reviewing before you raise
Three habits keep spend managed instead of merely capped.
- Question every increase: before you approve a request, confirm that the extra spend reflects work that needs it rather than a symptom of something else, such as an expensive default or a task left running.
- Question every repeat, too: a repeated raise on the same group’s cap can mean usage is growing, or it can mean the cap was set below what members actually need, which blocks real work rather than reducing underlying spend. The review’s job is to ask which is happening: adjust the settings when usage is the problem, and re-base the cap when the cap is.
- Review the caps on a cadence, in both directions: check which members and groups are reaching their caps and which are underutilizing them, so you can pre-empt requests instead of reacting to them and rebalance spend across the organization.
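The three habits can be sketched as a first-pass triage rule. The thresholds, field names, and the `triage` helper are assumptions for illustration; in particular, the share of avoidable spend is something you’d estimate during the review, not a field the analytics are assumed to report.

```python
from dataclasses import dataclass

# ASSUMPTION: placeholder thresholds; tune them to your own data.
NEAR_CAP = 0.9
UNDERUSED = 0.4
MOSTLY_AVOIDABLE = 0.5


@dataclass
class GroupMonth:
    """Hypothetical summary of one capped group's month."""
    cap: float
    spend: float
    avoidable_share: float  # e.g. routine work on the most capable model
    prior_raises: int


def triage(group: GroupMonth) -> str:
    """Suggest where a reviewer should look first."""
    utilization = group.spend / group.cap
    if utilization >= NEAR_CAP:
        if group.avoidable_share >= MOSTLY_AVOIDABLE:
            return "adjust settings"      # usage is the problem
        if group.prior_raises > 0:
            return "re-base cap"          # repeated raises for real work
        return "review request"           # first raise: question it
    if utilization <= UNDERUSED:
        return "consider lowering cap"    # review in the other direction
    return "no change"


print(triage(GroupMonth(5_000, 5_000, 0.7, 0)))  # adjust settings
print(triage(GroupMonth(5_000, 4_800, 0.1, 2)))  # re-base cap
print(triage(GroupMonth(5_000, 1_000, 0.1, 0)))  # consider lowering cap
```

The settings check comes before the re-base check on purpose, so a repeated raise can’t lock in spend that a better default would remove.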
Reading your spend
Three surfaces answer three kinds of questions, so use the one that fits.
| Surface | What it answers | Use it for |
|---|---|---|
| The analytics dashboard | Adoption and spend trends: spend by model, top consumers, where usage is climbing | Your regular review |
| Analytics chat | Ad-hoc questions in plain language (“who spent the most this month, and on which model?”) | A one-off question that doesn’t need a report |
| The Analytics API | The same usage and cost data, pulled programmatically into your own finance tooling | Reconciliation and chargeback; a Primary Owner generates the key |
For a group-by-group read, the Analytics API breaks usage and cost down by group, and the dashboard’s Skills view filters by group. The spend CSV is per member, so join it to your group mapping for a group view of anything else. When automating, reach for the right tool: the Analytics API reads usage, while the Spend Limits API (Lesson 9) sets per-member caps.
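A minimal sketch of that join, assuming both files identify members by email and each member belongs to one group. The column names (`email`, `spend`, `group`) and the sample rows are hypothetical, so match them to the headers in your actual export.

```python
import csv
import io
from collections import defaultdict
from decimal import Decimal
from typing import TextIO


def spend_by_group(spend_file: TextIO, mapping_file: TextIO) -> dict[str, Decimal]:
    """Roll a per-member spend CSV up to groups (hypothetical column names)."""
    # ASSUMPTION: one group per member; a repeated email keeps its last row.
    group_of = {
        row["email"].lower(): row["group"] for row in csv.DictReader(mapping_file)
    }
    totals: defaultdict[str, Decimal] = defaultdict(Decimal)
    for row in csv.DictReader(spend_file):
        # Members missing from the mapping are kept under "unmapped".
        group = group_of.get(row["email"].lower(), "unmapped")
        totals[group] += Decimal(row["spend"])
    return dict(totals)


# ASSUMPTION: sample data standing in for the two real files.
spend_csv = (
    "email,spend\n"
    "ana@example.com,120.50\n"
    "Ben@example.com,80.00\n"
    "cy@example.com,40.25\n"
    "dee@example.com,10.00\n"
)
mapping_csv = (
    "email,group\n"
    "ana@example.com,Platform\n"
    "ben@example.com,Platform\n"
    "cy@example.com,Support\n"
)

totals = spend_by_group(io.StringIO(spend_csv), io.StringIO(mapping_csv))
for group, amount in totals.items():
    print(group, amount)
# Platform 200.50
# Support 40.25
# unmapped 10.00
```

Keeping an unmapped bucket means the group totals still add up to the CSV’s total, and it flags gaps in your mapping.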
Pluto’s spend governance
Pluto set a mid-range model as the organization default and reviews the dashboard monthly. In month two, Platform hit its cap and an increase request landed; the review showed most of that spend was the most capable model running routine pull-request summaries, so Pluto lowered the default model on the Engineering role that Platform’s members hold and left the cap where it was. The next month, Platform ran under its cap with the same volume of work.
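A small sketch comparing the three moves available in a month like Pluto’s: raise the cap, change the default, or set an effort cap. The task counts, cost units, and cap values are invented for illustration and are not Pluto’s figures; it also assumes routine work follows the default model while members doing complex work still pick the most capable one.

```python
# ASSUMPTION: relative cost units and task counts, all hypothetical.
MODEL_COST = {"mid": 1, "top": 3}
EFFORT_COST = {"medium": 1, "high": 2}
ROUTINE_TASKS, COMPLEX_TASKS = 800, 200


def next_month(cap: int, default_model: str, effort: str) -> tuple[int, bool]:
    """Return (spend, whether the cap was hit) for the same volume of work."""
    routine = ROUTINE_TASKS * MODEL_COST[default_model]
    complex_work = COMPLEX_TASKS * MODEL_COST["top"]  # members opt up for these
    demand = (routine + complex_work) * EFFORT_COST[effort]  # effort applies role-wide
    return min(demand, cap), demand >= cap


print(next_month(5_500, "top", "high"))    # no change:      (5500, True)
print(next_month(6_500, "top", "high"))    # raise the cap:  (6000, False)
print(next_month(5_500, "mid", "high"))    # change default: (2800, False)
print(next_month(5_500, "top", "medium"))  # effort cap:     (3000, False)
```

All three moves clear the cap in this toy model, but only raising it increases spend. The effort cap also applies to the complex work, while the default change touches only the routine tasks.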
1 · Your decision
What is your spend-governance posture: where the defaults sit, how often you review, and what happens before a cap moves?
2 · The choices you can make
This decision is a judgment call, not a list of options. It comes down to two questions: how often you review, and whether any group’s spend needs its own review on top.
- How often you review: start monthly, because once the defaults are set, spend moves slowly, and a monthly pass over the analytics dashboard is enough to catch a trend while you still have levers to pull. Tighten to weekly or biweekly while the picture is still forming (e.g., the first months of a rollout, a new surface or group coming online, or a budget with no headroom) and stretch back out once reviews stop turning up changes.
- Whether a regulated group needs its own review: if a regulated group’s spend needs separate oversight, give it its own review and its own owners, on top of whichever cadence the rest of the organization runs.
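One way to write the two calls down as a rule you can revisit. The lesson leaves the choice between weekly and biweekly to you, so the split by number of signals below is an assumption, as are the function name and the sample group and owner.

```python
def review_plan(signals: list[str], regulated_owners: dict[str, str]) -> dict:
    """Hypothetical helper: pick a cadence and list any separate reviews."""
    # ASSUMPTION: one sign of an unsettled picture means biweekly, more means weekly.
    if not signals:
        cadence = "monthly"
    elif len(signals) == 1:
        cadence = "biweekly"
    else:
        cadence = "weekly"
    # Regulated groups get their own review in addition to the main cadence.
    return {"cadence": cadence, "separate_reviews": dict(regulated_owners)}


print(review_plan([], {}))
# {'cadence': 'monthly', 'separate_reviews': {}}
print(review_plan(["early rollout", "no headroom"], {"Payments": "Compliance lead"}))
# {'cadence': 'weekly', 'separate_reviews': {'Payments': 'Compliance lead'}}
```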
3 · If you change this later
The default model, the effort caps, and the review cadence are all settings you adjust as data comes in; each change applies from that point.
Setup resources
When you’ve made the call, the default and effort caps live in your organization settings, the organization instructions live where you set them in Lesson 8, and the review runs off the analytics dashboard.
- Claude Enterprise consumption guide: how usage is metered, plus Analytics chat, the Analytics API, and organization instructions; the reading behind every spend review.
- How am I billed for my Enterprise plan?: how the bill is calculated, so a raise or a cut lands where you expect.
- Manage model access for your organization: per-role model access and effort caps, the levers behind your model and effort choices.
- Manage usage credits for Team and seat-based Enterprise plans: buying, tracking, and topping up the credit pool.
Lesson activity
- Write down your organization-wide default model, plus the default model and effort cap for any custom role that needs a different one.
- Set your organization-wide review cadence and put the first review on the calendar.
- Note the first three checks you’ll run when an increase request comes in.
- Draft the three lines you’ll add to your organization instructions.
- Write the member guidance, in your own voice, as the note you’ll send at rollout.
What to bring your budget owner: the defaults you’re proposing, the review cadence and who runs it, and the rule you’ll apply before approving any increase.
→ Record this in the work-along companion, section Lesson 10.
What’s next
The next module, Visibility, covers what you can measure and how long conversation data is kept: the record you produce when someone asks what happened.