This is the first of the five decisions, Structure & Identity. With your prerequisites confirmed, you are ready to make the decision every other decision sits inside: how many Claude organizations you run. First you’ll pin down what an organization is in Claude Enterprise, then you’ll make the call, then you’ll set up provisioning, which is how members arrive in the organization you land on.
What an organization is
In Claude Enterprise, an organization is the boundary around your members, groups, settings, and data, and each contract with Anthropic creates at least one. Organizations don’t share content: projects, conversations, artifacts, and custom skills made in one aren’t reachable from another, and organization settings in one don’t apply in another. Very large deployments can run a linked parent/child structure that softens parts of this. See the parent/child organization note for more.
From here on, “organization” refers to that boundary in Claude. The company you work for is “your company.”
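If it helps to see the boundary as a data model, here is a minimal sketch. The `Organization` class, its fields, and the sample names are all hypothetical, not a Claude API, and the sketch assumes standalone organizations with no parent/child link.

```python
from dataclasses import dataclass, field


@dataclass
class Organization:
    """Hypothetical model of the boundary (assumes no parent/child link)."""

    name: str
    members: set[str] = field(default_factory=set)
    content: set[str] = field(default_factory=set)  # projects, artifacts, skills
    settings: dict[str, str] = field(default_factory=dict)

    def inside_boundary(self, member: str, item: str) -> bool:
        # Both the member and the item must belong to this organization.
        return member in self.members and item in self.content


# Hypothetical names, for illustration only.
org_a = Organization("A", members={"ana"}, content={"roadmap-project"})
org_b = Organization("B", members={"ben"})
org_a.settings["example_setting"] = "on"

print(org_a.inside_boundary("ana", "roadmap-project"))  # True
print(org_b.inside_boundary("ben", "roadmap-project"))  # False
print(org_b.settings)  # {}
```

Each organization holds its own members, content, and settings, so no lookup leads from one to the other. The sketch models only the outer wall; it says nothing about the groups and permissions inside it.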
Pluto’s topology
Pluto has five business units but one Anthropic contract, one identity provider, and no requirement to wall off any unit’s data from the others, not even for the regulated Payments & Trust unit. So it runs one organization. Payments & Trust needs tighter controls than the rest, and Pluto meets that need with groups and permissions inside the one organization rather than splitting the unit into an organization of its own.
The interactive widget below lets you set the three inputs (contracts, identity providers, and data isolation) to your company’s answers and shows how changing any one of them moves the recommendation between one organization and several.
1 · Your decision
How many Claude organizations does your company run: one, or more than one?
2 · The choices you can make
| The choice | When you’d choose it | What it means and the impact it has |
|---|---|---|
| One Claude Enterprise organization | None of the three situations below is true of your company. | Your controls live in one place, your groups do the internal separation, and every later decision gets made once instead of once per organization. Separate spend caps, connector settings, or a stricter posture for one unit are group-and-role work inside the one organization, not reasons to split. |
| Several organizations, split along contract lines | Business units need separate contracts with Anthropic, not just separate cost centers on one bill. | Run one organization per separate contract, and treat each as its own rollout: the five decisions repeat per organization. |
| Several organizations, split along identity lines | You run distinct identity providers (e.g., one unit on Okta and another on Microsoft Entra ID) that can’t be joined into one shared sign-in. | Same as above: one organization per identity boundary, each configured on its own. |
| Several organizations, split along a data-isolation line | One part of the company must be walled off from another’s data, by regulation or contract. | Same as above, with the boundary drawn where the isolation requirement is, once your compliance owner confirms an organization boundary satisfies it. |
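The table boils down to one rule: run one organization unless at least one of three conditions holds. A minimal sketch of that rule follows. The names `Answers` and `recommend` and the three field names are hypothetical, and this is a reading of the table, not the widget’s own logic.

```python
from dataclasses import dataclass


@dataclass(frozen=True)
class Answers:
    """Hypothetical names for the three inputs in the table."""

    separate_contracts: bool  # separate contracts, not just cost centers
    unjoinable_idps: bool     # identity providers that can't share one sign-in
    data_wall_required: bool  # isolation required by regulation or contract


def recommend(answers: Answers) -> str:
    checks = [
        ("contract", answers.separate_contracts),
        ("identity", answers.unjoinable_idps),
        ("data-isolation", answers.data_wall_required),
    ]
    # Keep the name of every condition that forces a split.
    walls = [name for name, applies in checks if applies]
    if not walls:
        return "one organization"
    return "several organizations, split along: " + ", ".join(walls)


pluto = Answers(False, False, False)
print(recommend(pluto))  # one organization

two_idps = Answers(False, True, False)
print(recommend(two_idps))  # several organizations, split along: identity
```

Spend caps, connector settings, and a stricter posture for one unit are deliberately not inputs, because none of them changes the count.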
3 · If you change this later
Splitting one organization or merging two requires a full rebuild. Because nothing crosses the organization boundary, splitting one organization into two means standing up a second organization, sorting out domain verification across both, and re-provisioning the members who move. Merging two organizations into one runs into the same wall from the other side. Both are disruptive for the people affected, so weigh that cost before you commit to the change.
Adding a separate second organization later is cheaper than pulling apart one organization you consolidated too much.
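One rough way to size a split before committing is to list the rebuild steps and the content that would stay behind. The sketch below assumes you can inventory content by owner; `Item`, `plan_split`, and the sample data are hypothetical, and the steps are only the three named in this section, not a full migration plan.

```python
from dataclasses import dataclass


@dataclass(frozen=True)
class Item:
    """Hypothetical inventory record: one piece of content and its owner."""

    name: str
    owner: str


def plan_split(movers: set[str], items: list[Item]) -> dict[str, list[str]]:
    steps = [
        "stand up the second organization",
        "sort out domain verification across both",
    ]
    # One re-provisioning step per member who moves.
    steps += [f"re-provision {member}" for member in sorted(movers)]
    # Content the movers own stays in the original organization.
    left_behind = sorted(item.name for item in items if item.owner in movers)
    return {"steps": steps, "left_behind": left_behind}


# Hypothetical sample data.
inventory = [Item("audit-project", "ana"), Item("faq-skill", "ben")]
plan = plan_split({"ana", "cy"}, inventory)
print(len(plan["steps"]))   # 4
print(plan["left_behind"])  # ['audit-project']
```

Both lists grow with the number of people who move, which is where the disruption comes from.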
Set up resources
With your organization boundary set, choose how to provision members into it. There are two paths, and both run through the identity provider you set up as a prerequisite. Just-in-time (JIT) provisioning creates a member the first time they sign in. Directory sync (SCIM) pushes members, and their group memberships, from your directory ahead of time. With JIT alone, groups don’t sync; you create and maintain them by hand. The group decision in Lesson 5 reads the same either way.
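To make “pushes members and their group memberships” concrete, here is a sketch of the two resource shapes in the generic SCIM 2.0 core schema (RFC 7643). The helper functions, email address, and ID are hypothetical, your identity provider normally builds these payloads for you, and the attributes Claude expects may differ from this minimal set.

```python
import json

USER_SCHEMA = "urn:ietf:params:scim:schemas:core:2.0:User"
GROUP_SCHEMA = "urn:ietf:params:scim:schemas:core:2.0:Group"


def scim_user(user_name: str) -> dict:
    """Hypothetical helper: a minimal SCIM 2.0 User resource."""
    return {"schemas": [USER_SCHEMA], "userName": user_name, "active": True}


def scim_group(display_name: str, member_ids: list[str]) -> dict:
    """Hypothetical helper: a minimal SCIM 2.0 Group resource."""
    return {
        "schemas": [GROUP_SCHEMA],
        "displayName": display_name,
        # Each "value" is the ID the receiving service assigned to that user.
        "members": [{"value": member_id} for member_id in member_ids],
    }


# Hypothetical values, for illustration only.
user = scim_user("ana@example.com")
group = scim_group("Payments & Trust", ["user-id-1"])
print(json.dumps([user, group], indent=2))
```

Membership travels in the Group resource. A JIT-only setup never sends one, which is why its groups are maintained by hand.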
Directory sync automates the group structure and provisioning, so when people change teams in the directory, Claude follows. That matters for everything after this lesson: a control is only as accurate as the membership list underneath it. If your directory is already accurate, sync keeps your Claude groups matched to it with no manual upkeep.
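A small simulation shows the difference when someone changes teams. It is a sketch, assuming a sync simply makes the organization match the directory; every function, member, and the “Support” group is hypothetical, and real sync timing is ignored.

```python
from dataclasses import dataclass, field

Directory = dict[str, set[str]]  # member -> group names


@dataclass
class Org:
    """Hypothetical model: each provisioned member and their groups."""

    groups: Directory = field(default_factory=dict)


def jit_sign_in(org: Org, member: str) -> None:
    # JIT creates the member on first sign-in and never touches their groups.
    org.groups.setdefault(member, set())


def scim_sync(org: Org, directory: Directory) -> None:
    # Assumption: a sync copies members and groups from the directory.
    org.groups = {member: set(names) for member, names in directory.items()}


def out_of_date(org: Org, directory: Directory) -> list[str]:
    # Members whose groups in the organization differ from the directory.
    return sorted(m for m, g in org.groups.items() if g != directory.get(m, set()))


directory = {"ana": {"Payments & Trust"}, "ben": {"Support"}}
jit_org, scim_org = Org(), Org()

for member, names in directory.items():
    jit_sign_in(jit_org, member)
    jit_org.groups[member] |= names  # an admin assigns groups by hand
scim_sync(scim_org, directory)

directory["ben"] = {"Payments & Trust"}  # Ben changes teams
jit_sign_in(jit_org, "ben")
scim_sync(scim_org, directory)

print(out_of_date(jit_org, directory))   # ['ben']
print(out_of_date(scim_org, directory))  # []
```

In the JIT-only case, Ben keeps his old group, and whatever controls hang off it, until someone updates it by hand.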
- Important considerations before enabling SSO and JIT/SCIM provisioning: what to check before you turn provisioning on, including the parent/child structure note.
- How SCIM sync works for Enterprise organizations: how directory sync carries members and their group memberships into the organization.
- Set up JIT or SCIM provisioning: the steps for both provisioning paths.
- Set up single sign-on (SSO): the SSO configuration each organization needs in place before provisioning turns on.
Lesson activity
Use the interactive widget above as your workspace: set each of the three inputs to your company’s answer and read the recommendation. Then decide your count: one organization or several, and, if several, which input draws each wall and where it goes.
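One way to work out the count and the walls is to label each business unit with its contract, identity provider, and data zone, then group units whose labels all match. This sketch assumes isolation needs can be written as simple zone labels; `Unit`, `partition`, the label values, and the names Unit B through Unit E are hypothetical placeholders.

```python
from collections import defaultdict
from dataclasses import dataclass, replace


@dataclass(frozen=True)
class Unit:
    """Hypothetical record: one business unit and its three inputs."""

    name: str
    contract: str
    idp: str        # joinable identity providers share one label
    data_zone: str  # assumption: units in one zone need no wall between them


def partition(units: list[Unit]) -> dict[tuple[str, str, str], list[str]]:
    # Units share an organization only when all three labels match.
    orgs = defaultdict(list)
    for unit in units:
        orgs[(unit.contract, unit.idp, unit.data_zone)].append(unit.name)
    return dict(orgs)


# Only Payments & Trust is named in the lesson; the rest are placeholders.
names = ["Payments & Trust", "Unit B", "Unit C", "Unit D", "Unit E"]
pluto = [Unit(name, "contract-1", "idp-1", "shared") for name in names]
print(len(partition(pluto)))  # 1

# What-if: a ruling requires a data wall around Payments & Trust.
walled = [replace(pluto[0], data_zone="isolated")] + pluto[1:]
print(len(partition(walled)))  # 2
```

The number of keys is your count, and the label that differs between two keys is the input that draws the wall between them.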
If the decision isn’t yours alone (a subsidiary’s counsel, a data-residency ruling, or an identity team that owns your directory has a say), the companion section doubles as the brief you hand the owner: the three inputs above, where you landed, and why.
→ Record this in the work-along companion, section Lesson 4.
What’s next
The next lesson covers what a group is, what a member gets when they belong to two groups (the union rule), and how to choose the pattern your groups follow.