In this lesson

By the end, you’ll be able to:
  • Name the two decisions that usually escalate beyond the Owner
  • Identify the right owner for each decision at your company
  • Read your intake results to see which decisions need extra attention at your company

You know the five decisions and the frame. Before you make any of them, you’ll name who owns each decision, then run an intake that flags the ones needing extra attention at your company. Leaving a decision without an owner is one of the quickest ways to stall a rollout.

Who owns a decision

Depending on your company’s size and rollout strategy, one person may own several of these decisions, or each may have a different owner. Titles vary too much across companies to be the guide, and some of these roles are new: your company may never have needed a “Claude spend owner” before. Instead, look for the characteristics the role requires: what the owner is accountable for and what they can commit.

| Decision | Who decides: look for | What they need from you |
| --- | --- | --- |
| Structure & Identity (organizations and groups) | • Owner (you) | Your proposed group structure and the directory groups it relies on. |
| | • Those who run your identity provider (IdP), such as Okta, Microsoft Entra ID, or Google Workspace | |
| | • Those who know what your directory can express, such as IT operations | |
| Access (surfaces and connectors) | • Owner (you) | Which groups get which surfaces and connectors, the phase order, and the workflow behind each write grant. |
| | • Those who lead or champion the teams using Claude and can speak to their daily work and tooling | |
| | • Those who answer for data risk and can sign off on connector access | |
| Governance (customization) | • Owner (you) | The governance posture options and what each asks of members. |
| | • Those who own change management and enablement, such as an AI Center of Excellence, plus your security lead if the posture isn’t yours alone to set | |
| Spend (caps and escalation) | • Owner (you) | Your proposed caps and the usage story behind them. |
| | • Those who can commit budget for this rollout, such as a finance partner or the executive whose line item this is | |
| Visibility (measurement and retention) | • Owner (you) | The options, your recommendation, and what each costs to change. |
| | • Those who answer for data risk, such as security, legal, or compliance, wherever that lives in your company | |

The table above is a guide to who should be involved in these decisions, not a rule. If a decision has no obvious owner, take the characteristics in the “Who decides: look for” column to whoever runs the function nearest to it and ask who should grow into the responsibility. Two of the five usually land with someone other than you: Spend, with whoever commits the budget, and Visibility, with whoever answers for data risk.

Pluto’s owners

| Decision | Owner at Pluto | Why they were selected |
| --- | --- | --- |
| Structure & Identity | IT lead (holds Pluto’s Owner role) | Runs Pluto’s identity provider and knows what the directory can express |
| Access | IT lead, with the risk lead for Payments & Trust signing off on any connector grant that writes | Same owner as the directory and sign-in; a write-capable connector adds data risk, so the risk lead co-signs those grants |
| Governance | AI Center of Excellence (CoE) lead, with the IT lead holding the settings behind it | The CoE owns change management and enablement; how customizations spread is their function |
| Spend | CFO’s delegate | Holds the budget line the rollout draws on |
| Visibility | Risk lead for Payments & Trust | Answers for data risk under Pluto’s financial regulation |

Lesson activity

This lesson’s interactive widget is the intake questionnaire. It asks about your company’s shape, your directory, your regulated work, and your mandate, then flags the decisions that need extra attention, with the reason for each flag. The decisions are already in the order they have to be made, and you can copy the result into your companion.

→ Record this in the work-along companion, section Lesson 2.

Downloads

  • Work-along companion (Word)

    The editable Word version of the rollout plan you fill in lesson by lesson.

  • Work-along companion (PDF)

    The same rollout plan as a fillable PDF.

What’s next

In the next lesson, you lay down the last of the groundwork: where you’ll work, the roles that gate your organization settings, the six prerequisites to confirm before the first decision, and domain claiming.