You’ve named the owners and stakeholders for each decision. Before you make the first one, you’ll cover three areas of groundwork in turn:
- Where you’ll be working: the three places you’ll administer Claude Enterprise.
- Who can do what: the roles that gate every action in your organization settings.
- The prerequisite check: six items to confirm before you choose a group structure, including domain claiming.
Your identity team may already have much of this in place for other systems. Your task here is to find out what is still missing and who owns getting it done.
Where you’ll be working
You administer Claude Enterprise from three places, and knowing which one holds what saves you from hunting for a setting in the wrong place. A fourth place, Claude Code’s managed settings, belongs to your platform lead (Lesson 6).
- Organization settings: most of the controls in this course (groups and roles, connectors, governance, spend, and visibility). You go here to change what a group is allowed to do.
- Your identity provider (IdP), such as Okta or Microsoft Entra ID: group definitions and membership, which Claude reads through the identity sync. You go here to change who is in a group.
- Claude Console: API keys and developer access, run as a separate organization with its own admin model. You go here to manage API access, which the settings above don’t govern.
A common mix-up is between the first two: if your groups sync, you change membership in your identity provider and permissions in Organization settings.
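One way to keep the three places straight is to write the split down as a lookup. This is a minimal sketch that assumes your groups sync from the IdP. The task labels and the `where_to_change` helper are hypothetical names for illustration, not product terms or an API.

```python
from enum import Enum


class Place(Enum):
    ORG_SETTINGS = "Organization settings"
    IDP = "Identity provider"
    CONSOLE = "Claude Console"


# Hypothetical task labels. Assumption: groups sync from the IdP.
ROUTES = {
    "group membership": Place.IDP,            # who is in a group
    "group permissions": Place.ORG_SETTINGS,  # what a group may do
    "connectors": Place.ORG_SETTINGS,
    "spend": Place.ORG_SETTINGS,
    "api keys": Place.CONSOLE,                # separate org, own admin model
}


def where_to_change(task: str) -> str:
    """Hypothetical helper: return the place that holds the given task."""
    return ROUTES[task.lower()].value


print(where_to_change("group membership"))   # → Identity provider
print(where_to_change("group permissions"))  # → Organization settings
```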
Who can do what
Every member holds a role: one of the four built-in roles (Primary Owner, Owner, Admin, User) or a custom role you define. That role gates every action in your organization settings. The exact capabilities of each built-in role shift as the product evolves, so see the Roles and permissions article for the current capability matrix. Lesson 5 covers User, Admin, and custom roles in full as part of the group design. The admin side matters now because it determines who can enact the decisions this course walks through.
The prerequisite check
The first decision you’ll make is Structure & Identity. It takes the most work to change later, so prepare for it carefully. Six prerequisites should be in place before you choose a group structure. Four are must-dos: three block group setup outright, and one is your insurance against locking yourself out. The other two can run in parallel.
| Prerequisite | Why it matters | Must-do before setup? |
|---|---|---|
| At least two members are assigned the Owner role directly, not through a group; if you use IdP role mappings, they are also in the group mapped to Owner before you save the mapping | Keeps a misconfigured group sync from locking your own team out of the settings that would fix it | Yes: your lockout insurance; do it before you configure single sign-on |
| The identity provider connection is configured and single sign-on is enforced | Claude reads groups from your IdP; no connection, no sync | Yes: blocks group setup |
| The provisioning app is set up in your identity provider | This is the IdP side of the sync; without it, groups don’t push | Yes: blocks group setup |
| Your domain is verified and claiming is on | Until claiming is on, members on your domain can sign up outside your organization, where none of your controls reach them | Yes: blocks group setup |
| You have a naming convention for the Claude groups you’ll create | Easy to agree on before groups exist; renaming later just needs a resync | No: can run in parallel |
| The billing owner is identified | Needed for the contract and for the spend decisions (Lessons 9 and 10) | No: not needed until the spend decisions |
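The last column of the table amounts to a gate: group setup waits on the four must-dos and ignores the other two. A minimal sketch of that gate follows. The short prerequisite names and both helper functions are hypothetical labels for the table’s rows, and nothing here reads your real configuration.

```python
# Hypothetical short names for the six rows, in table order.
# The boolean is the "Must-do before setup?" column.
PREREQUISITES = (
    ("two owners", True),
    ("sso enforced", True),
    ("provisioning app", True),
    ("domain claimed", True),
    ("naming convention", False),
    ("billing owner", False),
)


def open_must_dos(done: set[str]) -> list[str]:
    """Hypothetical helper: must-dos not yet in place, in table order."""
    return [name for name, must_do in PREREQUISITES
            if must_do and name not in done]


def ready_for_group_setup(done: set[str]) -> bool:
    """Hypothetical helper: True once no must-do remains open."""
    return not open_must_dos(done)


print(open_must_dos({"two owners", "sso enforced", "billing owner"}))
# → ['provisioning app', 'domain claimed']
```

Finishing a parallel item such as the billing owner early is fine, but it does not move the gate.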
A closer look at two prerequisites
Two of these prerequisites deserve a closer look than the table gives them: your lockout insurance and domain claiming.
For lockout insurance, give at least two members the Owner role. Without IdP role mappings, assign them directly by name, so a group-sync error can’t take admin access away. With IdP role mappings, put those same people in the group mapped to Owner before you save the mapping. Once mappings are on, a direct assignment alone won’t restore your access; only the Primary Owner, who is never auto-removed, can.
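The rule changes depending on whether role mappings are on, which is easy to miss. This rough sketch models it as a set check. It assumes the Primary Owner is not counted as one of the two, and the function names and member names are hypothetical.

```python
MIN_OWNERS = 2  # "at least two members"


def insured_owners(direct: set[str], mappings_on: bool,
                   owner_group: set[str]) -> set[str]:
    """Hypothetical helper: named Owners whose access you can rely on.

    Assumption: the Primary Owner is not included in `direct`.
    """
    if mappings_on:
        # A direct assignment alone is not enough: the member must also
        # be in the IdP group mapped to Owner.
        return direct & owner_group
    return set(direct)


def has_lockout_insurance(direct: set[str], mappings_on: bool,
                          owner_group: set[str]) -> bool:
    """Hypothetical helper: True if enough Owners are covered."""
    return len(insured_owners(direct, mappings_on, owner_group)) >= MIN_OWNERS


owners = {"ana", "ben"}  # hypothetical members
print(has_lockout_insurance(owners, False, set()))   # → True
print(has_lockout_insurance(owners, True, {"ana"}))  # → False
```

In the second call, both members hold the role directly, but only one is in the mapped group, so that mapping is not yet safe to save.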
The Primary Owner deserves special attention because it holds actions no other role can perform, and a couple of them come back later in the course. Give each admin the least-powerful role that covers their job, and keep the Primary Owner out of day-to-day admin duty. If the Primary Owner isn’t you, find out now who should hold this role.
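Choosing the least-powerful role can be sketched as walking the roles from weakest to strongest and stopping at the first one that covers the job. This assumes the order User, Admin, Owner. The capability names are placeholders, not the real matrix (take that from the Roles and permissions article), and `least_powerful_role` is a hypothetical helper.

```python
from typing import Optional

# Assumed order, weakest first. Primary Owner is left out on purpose,
# to keep it out of day-to-day admin duty.
ROLE_ORDER = ("User", "Admin", "Owner")

# Placeholder capabilities, NOT the product's actual capability matrix.
EXAMPLE_MATRIX = {
    "User": {"task a"},
    "Admin": {"task a", "task b"},
    "Owner": {"task a", "task b", "task c"},
}


def least_powerful_role(needed: set[str],
                        matrix: dict[str, set[str]]) -> Optional[str]:
    """Hypothetical helper: first role that covers every needed task."""
    for role in ROLE_ORDER:
        if needed <= matrix[role]:  # subset check
            return role
    return None  # no day-to-day role covers the job


print(least_powerful_role({"task b"}, EXAMPLE_MATRIX))  # → Admin
print(least_powerful_role({"task d"}, EXAMPLE_MATRIX))  # → None
```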
The other prerequisite that deserves its own explanation is domain claiming. Before your organization existed in Claude, people at your company may have signed up for non-Enterprise accounts with their work email. Until you claim your domain, those accounts sit outside your organization, as does everything the members do in them. Verifying the domain proves you own it; claiming is the separate step that routes everyone signing in with that domain’s address into your organization. Once claiming is on, every future sign-up on the domain lands inside your controls. The help center’s domain-claiming and account-migration articles carry the exact steps.
Domain claiming comes last among the four must-do prerequisites for a reason. Everyone on the domain needs a way to sign in once their account moves, so turning it on requires this groundwork first:
- Your domain is verified
- Organization creation on it is restricted
- Single sign-on is enforced (not just configured)
- Provisioning is live
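All four conditions have to hold at once, and “configured” single sign-on does not count. A minimal sketch of that check follows. The `DomainState` fields, the three SSO labels, and `claim_blockers` are hypothetical names for your own tracking, not settings exposed by the product.

```python
from dataclasses import dataclass


@dataclass(frozen=True)
class DomainState:
    """Hypothetical record of where your groundwork stands."""
    verified: bool
    org_creation_restricted: bool
    sso: str  # assumed labels: "off", "configured", or "enforced"
    provisioning_live: bool


def claim_blockers(state: DomainState) -> list[str]:
    """Hypothetical helper: groundwork still missing before you claim."""
    checks = (
        (state.verified, "verify the domain"),
        (state.org_creation_restricted, "restrict organization creation"),
        (state.sso == "enforced", "enforce single sign-on"),
        (state.provisioning_live, "make provisioning live"),
    )
    return [action for passed, action in checks if not passed]


print(claim_blockers(DomainState(True, True, "configured", True)))
# → ['enforce single sign-on']
```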
A few things to know before you turn claiming on:
- It cannot be reversed.
- Members who already hold a personal account on your domain get a 30-day migration window, starting when you initiate the claim.
- Each of them chooses between bringing their existing conversations and projects into a new account in your organization, or starting fresh. Anyone who hasn’t chosen when the window closes gets a fresh account by default.
- Either way, custom skills don’t transfer in a personal-account migration, so members should export any they want to keep before migrating. A whole-organization Team-to-Enterprise migration is different: it retains members’ skills, which reappear once an admin re-enables them.
- Connected-app authorizations are revoked, so members reconnect each app and re-add any custom connectors from the new organization account, subject to your organization’s policy.
- The original personal account is deactivated in every case.
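Taken together, these points mean the member’s choice changes only one outcome. The sketch below models a personal-account migration to show that. The 30-day window starts when you initiate the claim (confirm the deadline the product shows). The choice labels, function names, and example date are hypothetical.

```python
from datetime import date, timedelta
from typing import Optional

WINDOW = timedelta(days=30)  # 30-day window, starting when you initiate the claim


def window_closes(initiated: date) -> date:
    """Hypothetical helper: end of the 30-day migration window."""
    return initiated + WINDOW


def migration_outcome(choice: Optional[str]) -> dict[str, bool]:
    """Hypothetical helper: what remains after the window closes.

    `choice` is "bring", "fresh", or None if the member never chose.
    """
    if choice not in ("bring", "fresh", None):
        raise ValueError(f"unknown choice: {choice!r}")
    return {
        "conversations and projects": choice == "bring",
        "custom skills": False,       # export before migrating
        "app authorizations": False,  # revoked; reconnect afterward
        "personal account": False,    # deactivated in every case
    }


print(window_closes(date(2025, 3, 3)))  # → 2025-04-02
# Not choosing ends the same way as choosing to start fresh.
print(migration_outcome(None) == migration_outcome("fresh"))  # → True
```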
Your role here is to make this transition as smooth as possible: forewarn those members before you initiate, so nobody discovers the change only after their old account is gone. Consider sharing the following:
| Message | What to say |
|---|---|
| What’s happening | On [date] we’re bringing accounts on the [company] email domain into the company’s Claude organization. From that date you have a 30-day window to move your account. |
| The choice to make | Bring your existing conversations and projects into your new organization account, or start fresh. Either way, custom skills and connected apps won’t carry over, so save anything you rely on first. |
| The details of the transition | If you haven’t chosen when the 30-day window closes, you get a fresh account by default. Whichever you choose, your current personal account is deactivated. |
| What to expect | A reminder with your deadline arrives by email and in the product. |
| Questions | Contact [admin or help channel] with any questions. |
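If you want to fill in the bracketed placeholders and work out when to send the notice, a small template is enough. This is a shortened sketch of the message, not required wording. The 14-day lead time is an assumed default you can change, and the function names, company, channel, and date are hypothetical.

```python
from datetime import date, timedelta
from string import Template

NOTICE = Template(
    "On $date we're bringing accounts on the $company email domain into "
    "the company's Claude organization. From that date you have a 30-day "
    "window to move your account. Contact $contact with any questions."
)


def render_notice(company: str, claim_date: date, contact: str) -> str:
    """Hypothetical helper: fill the three placeholders in the notice."""
    return NOTICE.substitute(
        date=claim_date.isoformat(), company=company, contact=contact
    )


def send_by(claim_date: date, lead_days: int = 14) -> date:
    """Hypothetical helper: latest send date (assumed 14-day lead time)."""
    return claim_date - timedelta(days=lead_days)


claim = date(2025, 3, 17)  # hypothetical initiation date
print(send_by(claim))      # → 2025-03-03
print(render_notice("ExampleCo", claim, "#it-help"))
```

`substitute` raises an error if a placeholder has no value, which keeps a half-filled notice from going out.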
Pluto’s prerequisites
As Pluto’s deployment team worked through the prerequisites, domain claiming was their one real hurdle: about forty members, mostly engineers, were already using Claude on Pluto’s email domain. The IT lead sent the notice above two weeks before initiating the claim, and every one of those members came under Pluto’s control once claiming was on. The identity team connected single sign-on in the first week and also stood up the provisioning app. The admin roles, the two directly assigned Owners, and the group naming convention sit with the IT lead. The Primary Owner role stays with the CIO, deliberately out of daily use, and the billing owner is the CFO’s delegate.
Set up resources
These articles cover the groundwork above: SSO, provisioning, the roles matrix, and domain claiming, including what your members with personal accounts will see.
- Claim and migrate accounts on your domain: the steps to verify and claim your domain.
- Respond to an Enterprise domain claim on your Claude account: what your members with personal accounts see, so you can forewarn them.
- Move your personal Claude account to a Team or Enterprise organization: what happens to a member’s skills, connected apps, and history when they migrate.
- Migrate your organization from Team to Enterprise: how a whole-organization migration keeps members’ skills.
- Roles and permissions: the current capability matrix for each built-in role.
- Set up single sign-on (SSO): how to set up SSO, which you must enforce, not just configure, before you claim your domain.
- Set up JIT or SCIM provisioning: the provisioning that has to be live so everyone on your domain has a way in.
Lesson activity
Run down the six prerequisites and, for each, answer two questions: What is its current status, and who at your company owns getting it done? Any hard block that isn’t in place, and any prerequisite with no owner, must be resolved before you begin deciding settings.
→ Record this in the work-along companion, section Lesson 3.
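The activity has two separate stop conditions: an open hard block, and a missing owner on any prerequisite. A minimal sketch of applying both to your notes follows. The `Row` record, the `unresolved` helper, and the sample statuses and owners are hypothetical.

```python
from dataclasses import dataclass
from typing import Optional


@dataclass(frozen=True)
class Row:
    """Hypothetical worksheet row for one prerequisite."""
    name: str
    hard_block: bool
    in_place: bool        # question 1: current status
    owner: Optional[str]  # question 2: who owns getting it done


def unresolved(rows: list[Row]) -> list[str]:
    """Hypothetical helper: items to resolve before deciding settings."""
    issues = []
    for row in rows:
        if row.hard_block and not row.in_place:
            issues.append(f"{row.name}: not in place")
        if not row.owner:
            issues.append(f"{row.name}: no owner")
    return issues


sample = [
    Row("domain claimed", True, False, "IT lead"),
    Row("naming convention", False, False, "IT lead"),  # open but owned: fine
    Row("billing owner", False, False, None),
]
print(unresolved(sample))
# → ['domain claimed: not in place', 'billing owner: no owner']
```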
What’s next
In the next module, you’ll decide how many Claude Enterprise organizations to run and design your groups.