In this lesson
By the end, you’ll be able to
  • Describe the three spend cap levels and predict which one applies to a given member
  • Explain what a member experiences at a cap and how their request reaches an Owner
  • Decide where caps sit for your organization and who owns the escalation

This is the fourth of the five decisions, Spend. You’ve set the rules for what members build. This lesson covers spend caps: the three levels they sit at, what happens when a member hits one, and who owns the escalation.

What caps are and where they sit

Spend caps come in three levels, from widest to narrowest:

  1. The organization ceiling: the total your organization can draw in a given month; no group cap or per-member override lets anyone draw beyond it.
  2. Group caps: per-member limits that every member of a group inherits, sized to that group’s typical usage.
  3. Per-member overrides: a specific member’s own limit, set individually, above or below their group’s number.

Under the group caps sits a seat default limit, set under Spending defaults: the number a member gets before any group cap or override is set. When a member belongs to two groups that both carry a cap, one organization-wide setting (Multi-group spend limit, under Spending defaults) decides whether the higher or the lower group cap wins. Set it deliberately: unlike the permissions union rule from Lesson 5, where the broader grant always wins, here the decision is yours.
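
To predict which number applies to a given member, it can help to write the levels out as a lookup. This is a minimal sketch of the rules as this lesson and the Claude Enterprise consumption guide describe them, not the product’s implementation. An override replaces any group cap; the function names and all amounts are hypothetical.

```python
from typing import Literal, Optional


def member_limit(
    seat_default: int,
    group_caps: list[int],
    override: Optional[int],
    multi_group: Literal["higher", "lower"],
) -> int:
    """Hypothetical helper: the monthly limit that applies to one member."""
    if override is not None:
        # An override wins, above or below the group's number.
        return override
    if not group_caps:
        # No capped group, so the seat default applies.
        return seat_default
    if len(group_caps) == 1:
        # One capped group, so the member inherits its cap.
        return group_caps[0]
    # The Multi-group spend limit setting picks between group caps,
    # with the seat default included in the comparison.
    candidates = group_caps + [seat_default]
    return max(candidates) if multi_group == "higher" else min(candidates)


def room_left(limit: int, spent: int, ceiling: int, org_spent: int) -> int:
    """Hypothetical helper: the organization ceiling bounds every member limit."""
    return max(0, min(limit - spent, ceiling - org_spent))


# Illustrative amounts only.
print(member_limit(50, [100, 200], None, "lower"))   # 50
print(member_limit(50, [100, 200], None, "higher"))  # 200
print(member_limit(50, [100, 200], 80, "higher"))    # 80
print(room_left(200, 150, 10_000, 9_980))            # 20
```

In the last line, the member has 50 left under their own limit but can draw only 20, because that is all the ceiling has left.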

How caps work in practice

When a member hits their cap, their usage is paused. A pause is not an outage, and no work is queued to run later. The member can’t use Claude beyond the cap until their limit resets with the new month, or until an approved request lifts it. The member also sees an in-app prompt to request more, and the request routes to your Admins and Owners to approve or deny.
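
The pause has two exits, which a small state model can make concrete. This is a rough sketch with hypothetical names and amounts. Usage can go slightly over a limit before it pauses.

```python
from dataclasses import dataclass


@dataclass
class MemberUsage:
    """Hypothetical model of one member's monthly usage."""

    limit: int
    spent: int = 0

    @property
    def paused(self) -> bool:
        return self.spent >= self.limit

    def use(self, cost: int) -> bool:
        """Return False when paused; the work is not queued for later."""
        if self.paused:
            return False
        # Usage can go slightly over the limit before it pauses.
        self.spent += cost
        return True

    def approve_increase(self, new_limit: int) -> None:
        """Exit 1: an approved request lifts the limit."""
        self.limit = new_limit

    def start_new_month(self) -> None:
        """Exit 2: usage resets."""
        self.spent = 0


member = MemberUsage(limit=100)  # illustrative amount
member.use(100)
print(member.use(5))  # False
member.approve_increase(150)
print(member.use(5))  # True
```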

One thing to watch for at scale: approvals sit with your Owners, but the budget usually sits with someone else, so in-product requests can wait days for a decision. Large organizations commonly route cap increase requests through their own ticketing system instead, since the Spend Limits API can list, approve, and deny requests as well as set limits.
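
One way such a bridge might look is a job that opens a ticket per pending request and pushes decided tickets back. In this sketch, every class and method name is a hypothetical stand-in, not the Spend Limits API’s real interface, so check the API reference for actual calls. It assumes the list call returns only undecided requests, and a dictionary stands in for your ticketing system.

```python
from typing import Protocol


class RequestClient(Protocol):
    """Hypothetical wrapper; these are not real Spend Limits API names."""

    def list_pending(self) -> list[str]: ...
    def approve(self, request_id: str) -> None: ...
    def deny(self, request_id: str) -> None: ...


def sync(client: RequestClient, tickets: dict[str, str]) -> None:
    """Open a ticket per new request and apply any decided ticket."""
    # Assumption: list_pending omits requests that are already decided.
    for request_id in client.list_pending():
        status = tickets.setdefault(request_id, "open")
        if status == "approved":
            client.approve(request_id)
        elif status == "denied":
            client.deny(request_id)


class FakeClient:
    """In-memory stand-in so the sketch runs without a network."""

    def __init__(self, pending: list[str]) -> None:
        self.pending = list(pending)
        self.decisions: dict[str, str] = {}

    def list_pending(self) -> list[str]:
        return list(self.pending)

    def approve(self, request_id: str) -> None:
        self.pending.remove(request_id)
        self.decisions[request_id] = "approved"

    def deny(self, request_id: str) -> None:
        self.pending.remove(request_id)
        self.decisions[request_id] = "denied"


client = FakeClient(["r1", "r2"])
tickets: dict[str, str] = {}
sync(client, tickets)       # first run opens two tickets
tickets["r1"] = "approved"  # the budget owner decides in ticketing
sync(client, tickets)       # second run applies that decision
print(client.decisions)     # {'r1': 'approved'}
```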

Rather than setting caps one member at a time, use the group cap as your scale mechanism: size it to the group’s typical usage and let membership do the assignment. A group cap is not a pooled budget the group shares, and it is not necessarily proportional to headcount. It answers “how much does one member of this group typically need?” Overrides are for specific exceptions, such as the analyst who runs a heavy monthly data analysis job with Claude Code. An override gives that analyst what they need without raising the cap for their entire group.
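
The difference between a per-member cap and a pool shows up as soon as usage is uneven. This sketch contrasts the two readings using hypothetical members and amounts; the pooled version is there only to show the misreading.

```python
GROUP_CAP = 100  # hypothetical per-member amount
spent = {"analyst": 100, "member_b": 10, "member_c": 20}  # hypothetical usage

# How a group cap works: each member is checked against it separately.
paused = [name for name, amount in spent.items() if amount >= GROUP_CAP]

# The misreading: treating cap times headcount as one shared pool.
pool_exhausted = sum(spent.values()) >= GROUP_CAP * len(spent)

print(paused)          # ['analyst']
print(pool_exhausted)  # False
```

The analyst is paused even though the group has drawn 130 of an imagined 300, because colleagues’ unused room does not transfer.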

Where per-member overrides multiply, a platform team can set them programmatically with the Spend Limits API, part of the Claude Enterprise Admin API (in public beta), instead of one by one by hand. Group caps stay in your organization settings. If the list of overrides keeps growing, treat that as a signal that those members need a group of their own, not a longer exception list.
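
You could turn that signal into a periodic check on your own membership export. In this sketch, the function name, the data shapes, and the 20% threshold are all assumptions; pick a threshold that fits your organization.

```python
def groups_to_split(
    members_by_group: dict[str, set[str]],
    overridden: set[str],
    threshold: float = 0.2,  # assumption: not a number from the lesson
) -> list[str]:
    """Hypothetical helper: groups whose override share exceeds the threshold."""
    return sorted(
        group
        for group, members in members_by_group.items()
        if members and len(members & overridden) / len(members) > threshold
    )


# Hypothetical groups and members.
groups = {
    "group_a": {"a1", "a2", "a3", "a4", "a5"},
    "group_b": {"b1", "b2", "b3", "b4", "b5"},
}
print(groups_to_split(groups, {"a1", "a2", "b1"}))  # ['group_a']
```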

Pluto’s caps

Pluto set an organization ceiling from the budget owner’s number and group caps sized to each unit’s typical member. After the first month’s usage review, the handful of Platform engineers whose Claude Code work ran well above the group’s typical usage got per-member overrides rather than a higher Platform cap. Raising the group cap would have lifted the limit for every engineer, including the ones already well within it, so the overrides target just the outliers who need the extra room. Payments & Trust reviews every request that touches its group.
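
The trade-off is easy to size: the extra room you authorize is the increase multiplied by the number of members who receive it. The headcounts and amounts in this sketch are made up for illustration and are not Pluto’s figures.

```python
def added_room(members: int, current_cap: int, new_limit: int) -> int:
    """Hypothetical helper: extra monthly draw authorized by an increase."""
    return members * (new_limit - current_cap)


# Assumed figures: 40 engineers, 4 outliers, a cap of 200 raised to 500.
raise_group_cap = added_room(40, 200, 500)
set_overrides = added_room(4, 200, 500)

print(raise_group_cap)  # 12000
print(set_overrides)    # 1200
```

Both routes unblock the same outliers. The figures are authorized room, not predicted spend, and the organization ceiling still bounds the total.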

The interactive widget below shows how a group cap and a per-member override combine for one member, and which cap your Multi-group spend limit setting applies when she belongs to two groups.

1 · Your decision

Where do caps sit for your organization (the ceiling, the group caps, any day-one overrides), and who owns the escalation when a member hits one?

2 · The choices you can make

This decision is a judgment call, not a toggle. It has two parts: how you set your caps, and who owns the escalation once they’re set. Weigh the two together.

You can lean on the Claude Enterprise consumption guide’s tier structure rather than inventing your own. It recommends defining consumption tiers by role type before rollout (light, standard, and power) so caps are assigned and adjusted consistently; chat is the lighter surface, and Claude Code and Cowork consume more per session.

Put a number on each tier from your own usage history, or from your account team’s sizing guidance if you have it. Record the date you set it, and treat it as an opening number you adjust against your own usage rather than as a target. Two things bound the number you land on: the organization ceiling your budget owner holds, and the surfaces you gave each group in Lesson 6.
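
A dated tier table also lets you check your opening numbers against the ceiling. Only the tier names in this sketch come from the consumption guide; the amounts, groups, headcounts, and date are placeholders, and it assumes each member is in one capped group with no override.

```python
from datetime import date

# Placeholder values; only the tier names come from the guide.
TIERS = {"light": 50, "standard": 150, "power": 400}
SET_ON = date(2025, 1, 1)  # record when you set the opening numbers
CEILING = 8_000

# Hypothetical groups: name -> (tier, headcount).
groups = {
    "group_a": ("light", 30),
    "group_b": ("standard", 20),
    "group_c": ("power", 10),
}

# Assumption: one capped group per member and no overrides.
full_draw = sum(TIERS[tier] * count for tier, count in groups.values())

print(f"Tiers set {SET_ON}: full draw {full_draw}, ceiling {CEILING}")
print(full_draw > CEILING)  # True
```

A full draw above the ceiling is not automatically wrong, but it does mean the ceiling could bind while some members are still inside their own caps. That is worth raising with your budget owner.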

Setting a cap comes down to three considerations, plus one constraint if you prepay, each weighed against how much usage history you have and the shape of the group’s work:

  1. Sized to typical usage: the usual fit. Size each group cap to the group’s typical member and let membership do the assignment.
  2. Tight, raised on evidence: when usage is genuinely unknown (no history, new surfaces), start tight and treat each request as the usage evidence you need to rightsize the budget. Raising on evidence means re-basing a group’s cap to observed usage once the first month backs it up, rather than approving small increments repeatedly.
  3. Planned room for spiky work: a group with month-end analyses or seasonal load gets a higher cap or overrides you set for the spike and remove afterward, instead of repeated emergency approvals.
  4. If you prepay usage credits: the ceiling is your remaining prepaid credit. At zero, usage pauses organization-wide until credits are added, so the budget owner is on every ceiling change.
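
Re-basing a cap (item 2) and the prepaid constraint (item 4) can be sketched as below. The lesson doesn’t prescribe a formula, so reading “typical” as the median, the 1.5 headroom factor, the rounding step, and the function names are all assumptions.

```python
import math
from statistics import median


def rebased_cap(usage: list[int], headroom: float = 1.5, step: int = 10) -> int:
    """Hypothetical helper: size a group cap from one month of member usage."""
    # Assumptions: typical means median; headroom and step are placeholders.
    return math.ceil(median(usage) * headroom / step) * step


def org_paused(remaining_credit: int) -> bool:
    """Hypothetical helper: with prepaid credits, usage pauses at zero."""
    return remaining_credit <= 0


first_month = [40, 55, 60, 70, 300]  # illustrative usage per member
print(rebased_cap(first_month))  # 90
print(org_paused(0))             # True
```

The median keeps one outlier (the 300) from inflating the cap; that member is an override candidate. Usage recorded under a tight cap is cut off at the cap, so the median reflects real demand only while fewer than half the members were paused.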

Decide the escalation split when you set the caps, not after the first request lands. Name the Owner who approves routine requests and agree on the approval range with the budget owner up front; anything that would move a group cap or the ceiling is the budget owner’s call, with your usage evidence attached. The exact split matters less than members knowing the request loop exists.
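
Written down, the split is a short routing rule. This sketch assumes the approval range is a maximum increase per request and that member requests above it also go to the budget owner; the names and the amount are hypothetical.

```python
from typing import Literal

APPROVAL_RANGE = 100  # placeholder; agree on yours with the budget owner


def route(target: Literal["member", "group_cap", "ceiling"], increase: int) -> str:
    """Hypothetical helper: who decides a cap increase."""
    if target != "member":
        # Moving a group cap or the ceiling is the budget owner's call.
        return "budget owner"
    # Assumption: member requests beyond the agreed range escalate too.
    return "Owner" if increase <= APPROVAL_RANGE else "budget owner"


print(route("member", 50))     # Owner
print(route("member", 250))    # budget owner
print(route("group_cap", 10))  # budget owner
```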

3 · If you change this later

Caps can be changed freely; each change applies from that point.

Set up resources

When you’ve made the call, you’ll set the ceiling, group caps, and any overrides in your organization settings.

Lesson activity

In many organizations the budget owner commits these numbers; if that’s your case, the companion section doubles as the brief you hand the budget owner. In your companion, draft:

  • The cap table: the ceiling, the per-group numbers, and the tier you picked for each group, with why that tier.
  • The members, if any, you already expect will need overrides.
  • The escalation split: what you approve same-day, what goes to the budget owner.
  • Which cap wins when a member is in two capped groups.
  • Your organization’s usage history (if available), shared alongside the table so the reasoning behind each cap arrives with the ask.

What to bring your budget owner: the cap table, the overrides you expect, the escalation split, and the usage history behind them.

→ Record this in the work-along companion, section Lesson 9.

Downloads

  • Work-along companion (Word)

    The editable Word version of the rollout plan you fill in lesson by lesson.

  • Work-along companion (PDF)

    The same rollout plan as a fillable PDF.

What’s next

The next lesson covers how you’re billed and the settings that move spend without touching a single cap, so that when a request lands, raising the number is your last option instead of your first.