This lesson covers the second of the five decisions: Access. You’ve created your groups. Now you grant them access to different Claude surfaces. A surface is a place your members use Claude, and your Claude Enterprise contract can include several (e.g., Claude chat, Claude Cowork, Claude Code, Claude for Microsoft 365).
Under most Claude Enterprise contracts, every surface the contract covers is available for your organization to switch on. Who can then use it depends on their role: members on the built-in roles get every surface that is on; a Custom-role member gets a surface only when you grant it. The work is deciding who gets which, and when, so that a surface reaches a group when your rollout strategy calls for it, rather than switching everything on at once. Two mechanics come before that decision: how a grant reaches a group, and the models these surfaces run on.
How access is granted
Two layers decide whether a group can use a surface, and both must allow it.
- The organization-wide toggle is the ceiling: each surface has an on/off switch for the whole organization. Off means nobody has it, regardless of what their role allows.
- The role grant decides who has access under that ceiling: once a surface is on organization-wide, you grant it to the roles attached to the groups that should have it. Attach the surface to a group’s role, and every Custom-role member of the group gets it (Lesson 5); leave it off the role, and that group doesn’t gain access to the surface.
End to end, the chain works like this: members land in a group, and the role applied to the group is what turns their access on.
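The two layers can be sketched as a short check. This is a minimal model of the rule, not a Claude API: the Member type, the can_use function, and the simplification that each member gets grants from a single role are all assumptions made for illustration.

```python
from dataclasses import dataclass, field


@dataclass
class Member:
    """Hypothetical type for illustration; not a Claude API object."""
    on_custom_role: bool
    # Assumption: one role supplies all of this member's surface grants.
    role_grants: set[str] = field(default_factory=set)


def can_use(surface: str, org_enabled: set[str], member: Member) -> bool:
    """Hypothetical helper: both layers must allow the surface."""
    # Layer 1: the organization-wide toggle is the ceiling.
    if surface not in org_enabled:
        return False
    # Built-in roles get every surface that is on.
    if not member.on_custom_role:
        return True
    # Layer 2: a Custom-role member needs an explicit grant.
    return surface in member.role_grants


org_enabled = {"Claude chat", "Claude Code"}
writer = Member(on_custom_role=True, role_grants={"Claude chat", "Claude Cowork"})
print(can_use("Claude chat", org_enabled, writer))    # True: on and granted
print(can_use("Claude Cowork", org_enabled, writer))  # False: granted but off
print(can_use("Claude Code", org_enabled, writer))    # False: on but not granted
```

The order of the checks carries the point: a role grant can never lift a member above the organization-wide toggle.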
Claude Code takes the same grant as any other surface: on for the organization, then attached to the roles of the groups that use it. Because it runs inside your engineering environment, it also carries a boundary configuration the other surfaces don’t have.
Those boundaries live in Claude Code’s managed settings, usually written by the platform or engineering lead who knows each team’s repositories, not by you. So when you grant Claude Code to a group, you decide which groups get it, and your platform lead configures which files, commands, and network destinations it can reach for each. Those managed settings can also pin Claude Code’s default model, though the models available to it stay governed on the Models page in your organization settings.
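To give you a sense of what your platform lead produces, here is a rough sketch that renders a small settings document as JSON. The paths, commands, domain, and model ID are hypothetical placeholders.

```python
import json

settings = {
    "permissions": {
        # Deny rules block matching actions (hypothetical paths and command).
        "deny": [
            "Read(./.env)",
            "Read(./secrets/**)",
            "Bash(curl *)",
        ],
        # Allow rules pre-approve matching actions (hypothetical values).
        "allow": [
            "Bash(npm run test *)",
            "WebFetch(domain:docs.example.com)",
        ],
    },
    # Pins the default model; placeholder value, not a real model ID.
    "model": "example-model-id",
}

rendered = json.dumps(settings, indent=2)
print(rendered)
```

A handful of rules like these is not a complete boundary. The right list depends on what each group’s code touches, which is why your platform lead writes it.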
Models: what a group’s conversations run on
Every new conversation starts on a default model, and on every surface that supports the setting, you control that default. Out of the box it follows Anthropic’s recommended default, which updates as models are released and retired. Where your chosen model isn’t available in a product, that product falls back to Anthropic’s recommendation.
To set the default yourself, choose an organization default:
- It holds through model releases until you change it. An Owner, a Primary Owner, or a member whose custom role has the Identity & Access permission can set it.
- Members can still switch models in their own conversations. That choice carries to their next one until you change the organization default, which resets those selections.
- A custom role can carry its own default model, overriding the organization default for its members.
- Alongside a default model, for the organization or for a role, you can set a default effort level, and a beta setting starts every new conversation on those defaults.
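These rules add up to an order of precedence for the default model, sketched here. The function, its parameters, and the model names are hypothetical.

```python
from typing import Optional


def starting_model(
    recommended: str,
    available: set[str],
    org_default: Optional[str] = None,
    role_default: Optional[str] = None,
) -> str:
    """Hypothetical helper: pick the default model for a new conversation."""
    # A role default overrides the organization default, which overrides
    # Anthropic's recommendation.
    chosen = role_default or org_default or recommended
    # If the product doesn't offer the model, fall back to the recommendation.
    return chosen if chosen in available else recommended


models = {"model-a", "model-b", "model-c"}  # placeholder names
print(starting_model("model-a", models, org_default="model-b"))  # model-b
print(starting_model("model-a", models, "model-b", "model-c"))   # model-c
print(starting_model("model-a", {"model-a"}, "model-b"))         # model-a
```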
You can also limit which models members can reach and how much effort they can pick. Effort is how much work the model puts into a response; higher effort costs more tokens. Both limits work at two levels:
- Organization-wide: you turn each model on or off for everyone and set an effort cap on each model that applies to every member; no custom role can allow more than that model’s cap.
- Per role: you can narrow further. Give a custom role a subset of models and its members see only those in the picker (Haiku models are always available and can’t be turned off), and cap the highest effort level they can pick on each model. Role-level limits apply only to Custom roles (Lesson 5).

You can find resources on choosing between models and model effort on Claude Academy.
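Both limits follow the same shape: the role can only narrow what the organization allows. A minimal sketch, using the five effort levels, placeholder model names, and helper functions invented for illustration; it also applies the rule that Haiku models are always available and can’t be turned off.

```python
from typing import Optional

# Effort levels, ordered from lowest to highest.
EFFORT_LEVELS = ["low", "medium", "high", "xhigh", "max"]
# Placeholder for the Haiku models, which are always available.
ALWAYS_ON = {"haiku"}


def visible_models(
    org_enabled: set[str], role_subset: Optional[set[str]] = None
) -> set[str]:
    """Hypothetical helper: the models a member sees in the picker."""
    # No role subset means the member sees everything the organization allows.
    allowed = org_enabled if role_subset is None else org_enabled & role_subset
    return allowed | ALWAYS_ON


def max_effort(org_cap: str, role_cap: Optional[str] = None) -> str:
    """Hypothetical helper: the highest effort allowed on one model."""
    if role_cap is None:
        return org_cap
    # The lower cap wins, so a role can never exceed the organization's cap.
    return min(org_cap, role_cap, key=EFFORT_LEVELS.index)


print(sorted(visible_models({"model-a", "model-b"}, {"model-b", "model-c"})))
# ['haiku', 'model-b']
print(max_effort("medium", "high"))  # medium
print(max_effort("high", "low"))     # low
```

Here model-c never appears, because listing a model on a role does nothing while it is off organization-wide.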
There are two main reasons to update the model default or restrict models for your organization:
- Spend: Models use tokens differently, so they cost different amounts to run. The most capable model is usually the most expensive place for routine work to happen. The help center’s article on how usage and length limits work covers how those limits differ by plan and model. Because most members run the model they see when they start a new task, the default steers most of your spend, and a model restriction caps what a group can spend per interaction. Lesson 10 goes into more detail on both as spend levers.
- Task fit: Coding teams, for example, may get more out of the most capable model as their starting point, while a team doing routine drafting may not need that level of capability. Because you can set the default per role, each group can start on the model that fits its work, and a restriction keeps a costly model out of the picker for a group that won’t benefit much from it.
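A back-of-the-envelope calculation shows why the default steers spend. Every number here is a made-up assumption, not a real price or usage figure: 1,000 tasks, 80% of them left on the default, and a capable model that costs five units per task against one unit for a lighter model.

```python
def total_cost(
    tasks: int, pct_on_default: int, default_cost: int, other_cost: int
) -> int:
    """Hypothetical helper: blended cost across two models, in abstract units."""
    on_default = tasks * pct_on_default // 100
    # Assumption: every task that leaves the default runs on the other model.
    switched = tasks - on_default
    return on_default * default_cost + switched * other_cost


# Made-up relative costs per task; not real prices.
CAPABLE, LIGHTER = 5, 1

print(total_cost(1000, 80, CAPABLE, LIGHTER))   # 4200: capable model as default
print(total_cost(1000, 80, LIGHTER, CAPABLE))   # 1800: lighter model as default
print(total_cost(1000, 100, LIGHTER, CAPABLE))  # 1000: capable model restricted
```

Under these assumptions the default alone more than halves the total, and the restriction removes the expensive path entirely.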
Pluto’s surfaces
Pluto gives Claude chat and Claude Cowork to every group, because its objective is broad daily use. Claude Code goes to Engineering and Platform, whose daily work is writing code. Payments-eng waits for Claude Code until Pluto’s visibility reporting is in place, which keeps Pluto’s constraint (no security escalation from Payments & Trust) intact. The remaining surfaces phase in group by group as the work calls for them.
Pluto fills its grid step by step (broad surfaces first, then the specialized ones) and stops at the one grant that can’t turn on yet: Claude Code for Payments-eng, which waits on visibility reporting.
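Pluto’s plan can also be written down as data, with the held-back grant recorded next to its reason. In this sketch the build_grid helper and the data layout are hypothetical, and “Other group” is a placeholder for any group that doesn’t write code.

```python
BROAD = ["Claude chat", "Claude Cowork"]
# "Other group" is a hypothetical placeholder for non-coding groups.
GROUPS = ["Engineering", "Platform", "Payments-eng", "Other group"]
CODE_GROUPS = ["Engineering", "Platform", "Payments-eng"]
# Grants that must wait, mapped to the condition they wait on.
GATES = {("Payments-eng", "Claude Code"): "visibility reporting"}


def build_grid(cleared: set[str]):
    """Hypothetical helper: return (granted, waiting) for the cleared conditions."""
    # Broad surfaces first, then the specialized one.
    planned = [(group, surface) for surface in BROAD for group in GROUPS]
    planned += [(group, "Claude Code") for group in CODE_GROUPS]

    granted = {group: [] for group in GROUPS}
    waiting = {}
    for group, surface in planned:
        gate = GATES.get((group, surface))
        if gate is not None and gate not in cleared:
            waiting[(group, surface)] = gate  # held back, with the reason
        else:
            granted[group].append(surface)
    return granted, waiting


day_one, held = build_grid(cleared=set())
print(day_one["Payments-eng"])  # ['Claude chat', 'Claude Cowork']
print(held)  # {('Payments-eng', 'Claude Code'): 'visibility reporting'}
```

Passing cleared={"visibility reporting"} moves the held grant into the granted column and changes nothing else.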
1 · Your decision
Which surfaces does each group get, and when do you phase them in?
2 · The choices you can make
This decision is a judgment call rather than a mechanical rule. There are two main considerations:
- Whether the surface changes the group’s daily work: grant on what the group needs and will use, not on what your contract happens to cover.
- Whether your rollout objective calls for holding a surface back: piloting Claude with one team before giving members access, or waiting on a review before a group gets a surface.
| The choice | When you’d choose it | What it means and the impact it has |
|---|---|---|
| Broad first, specialized where needed | Your rollout objective doesn’t call for holding a surface back, and only some groups’ daily work calls for the specialized surfaces. | Grant every group the general-purpose surfaces, where most members get their first value; holding the specialized ones back saves you from configuring boundaries for groups that would never use them. |
| Pilot, then widen | Your rollout objective calls for testing Claude with one team before giving members access. | Grant the surfaces to the pilot group alone and widen from there. What you learn from the pilot shapes the broad rollout; the other groups wait until your objective says widen. |
| Phased in behind a review | A constraint (the second half of your rollout objective) means a group must wait for a surface until a review clears. | Grant the surface only after the review clears; the constraint stays intact while the group waits. |
3 · If you change this later
Granting a surface later is cheap: it’s a role setting you can add any time. The expensive direction is taking one away: a group that has built its workflows on a surface loses a tool it relies on, mid-work, and revoking it is a change you’ll have to manage with those members.
Set up resources
When you’ve made the call, you’ll grant each surface through your organization’s roles. For any group getting Claude Code, loop in your platform lead at the same time, so the boundary configuration is ready when access is.
- Set up role-based permissions on Enterprise plans: granting a surface to a group through its role.
- Manage model access for your organization: organization-wide model access and effort caps, the per-role version of each, and which products those settings cover.
- Set a default model for your organization: the organization default model and default effort level, per-role default models, and how the same default can resolve to different models by surface.
- Choosing between models: guidance on model selection, from Claude Academy.
- Model effort: guidance on effort levels, from Claude Academy.
- How usage and length limits work: how limits differ by plan and model.
- Claude Code managed settings: the boundary configuration your platform lead owns.
Lesson activity
For each of your groups, mark the surfaces it gets on day one and the ones you’ll phase in later, and why. List separately every group getting Claude Code: that grant travels with a boundary-configuration task for your platform lead.
What to bring your platform lead and budget owner: for your platform lead, the list of groups getting Claude Code and what each group’s code touches; for the budget owner, a heads-up if you’re setting per-role default models, since that’s where the spend settings (Lesson 10) begin.
→ Record this in the work-along companion, section Lesson 6.
What’s next
Your groups can reach their surfaces. The next question is what Claude can reach on their behalf: the connectors that let it read from and act on your organization’s tools. The next lesson covers the three gates that decide whether a connector works for a member, and the one control worth deciding tool by tool: read-only or read-write.