This is the fifth of the five decisions: Visibility. You’ve set what your rollout costs. This lesson covers the three pieces of visibility (the Compliance API, OpenTelemetry, and retention) and the one decision among them that’s hard to walk back.
What visibility is for
The first four decisions you made configure what Claude does. Visibility is how you determine whether they’re working. Visibility also lets you answer specific after-the-fact questions with evidence: Which members touched a particular account? What did Claude produce in a sensitive conversation? How long is that conversation kept? These answers can only come from records you were already keeping.
That’s why you set visibility up before members get access, not after: the stretch between first access and the day you turn recording on is time with no content record behind it. Three pieces give you the coverage: the Compliance API (conversation content, plus audit log events), OpenTelemetry (how the surfaces are running), and retention (how long content is kept).
The Compliance API: your record of conversation content
The Compliance API is the content-carrying record. It carries activity feed events, chat data, and file content, so it can answer “what was said” and “what was shared,” not just “who logged in when.” Whether it meets a specific legal or regulatory requirement is your legal and compliance owners’ call.
It is generally available for Claude chat on Enterprise plans, excluding Public Sector organizations, and for Claude Platform customers. Coverage extends to Cowork (through Claude, Claude Desktop, and Claude Mobile) and to Claude Code (through the CLI and Claude Desktop), generally available for Enterprise customers. Both run on your organization’s existing Compliance Access Key and settings, so there is nothing extra to integrate. The help center’s Compliance API article links the setup documentation on Claude Platform Docs.
Integrate the API with the cloud access security broker (CASB), data loss prevention (DLP), eDiscovery, and security information and event management (SIEM) tools you already run. Many of those vendors have built integrations on the Compliance API, listed in Get started with Claude Compliance API integrations.
The Compliance API is easy to confuse with two other records:
- Audit logs are metadata-only. They record events (who did what when: admin and member actions) with no prompts and no completions. The Compliance API now includes audit log events too, so one record carries both, but the distinction still matters: when someone asks for content, metadata alone is the wrong answer.
- Full data exports are a separate Primary Owner capability, for pulling your organization’s data wholesale rather than reviewing it case by case.
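One way to keep the three records straight is to map each one to the questions it is meant to answer. The sketch below is a minimal lookup built from the descriptions above; the names `ANSWERS` and `records_for` and the question labels are hypothetical, and it calls no real API.

```python
# Hypothetical lookup: which record is meant to answer which kind of question.
ANSWERS = {
    "audit logs": {"who did what, when"},  # metadata only
    "Compliance API": {"who did what, when", "what was said", "what was shared"},
    "full data export": {"everything, wholesale"},  # bulk pull, not case-by-case review
}


def records_for(question: str) -> list[str]:
    """Return every record that is meant to answer this kind of question."""
    return [record for record, kinds in ANSWERS.items() if question in kinds]


print(records_for("who did what, when"))  # ['audit logs', 'Compliance API']
print(records_for("what was said"))       # ['Compliance API']
```

An event question has two valid sources; a case-by-case content question has only one.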
The Primary Owner enables the Compliance API. Access keys are scoped when they’re created. An Owner key covers that Owner’s organization only. A Primary Owner chooses the scope per key: either every organization under the parent, or a single child organization.
The decision that matters after that is who reads the record, because a record no one reviews isn’t actually a control. Many companies already have a place where security logs go (a SIEM or your security tooling’s central collection point) with an owner who reviews them. Route the Compliance API there, and Claude becomes one more source in a review process that already exists.
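Before requesting a key, it can help to work out which organizations it would reach. This is a minimal sketch of the scoping rules above, not the real key-creation flow; the function, its parameters, the role strings, and the organization names are all hypothetical.

```python
from typing import Optional


# Hypothetical model of key scope; names and role strings are illustrative only.
def key_scope(
    role: str,
    child_orgs: set[str],
    own_org: Optional[str] = None,
    single_org: Optional[str] = None,
) -> set[str]:
    """Return the set of organizations a newly created key would cover."""
    if role == "primary_owner":
        if single_org is None:
            return set(child_orgs)  # parent-wide key
        if single_org not in child_orgs:
            raise ValueError(f"{single_org} is not a child of the parent")
        return {single_org}  # key narrowed to one child organization
    if role == "owner" and own_org is not None:
        return {own_org}  # an Owner key never reaches past its own organization
    raise ValueError("expected a primary_owner, or an owner with own_org set")


orgs = {"org-a", "org-b"}
print(sorted(key_scope("primary_owner", orgs)))                      # ['org-a', 'org-b']
print(sorted(key_scope("primary_owner", orgs, single_org="org-b")))  # ['org-b']
print(sorted(key_scope("owner", orgs, own_org="org-a")))             # ['org-a']
```

If a reviewer only needs one organization’s record, the narrower key exposes less content to that integration.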
OpenTelemetry: how the surfaces are running
OpenTelemetry export sends operational telemetry to your observability stack: usage patterns and performance, and on some surfaces conversation content. Claude Code has a documented opt-in for logging prompts if your engineering team turns it on; by default its telemetry is operational data. Cowork’s export includes prompt content by default, so filter it in your collector if your policy requires. Treat OpenTelemetry as “how it’s running,” complementary to the Compliance API’s “what was said,” and optional: the Compliance API, not telemetry, is the record to rely on for content. If your platform team already runs an observability stack, this is a routing task for them.
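Filtering prompt content out of telemetry amounts to dropping attributes before the telemetry is stored. The sketch below shows that logic with an allowlist; the attribute names come from Claude Code’s monitoring documentation, so check a real export for the keys your surfaces send. In practice your platform team would likely express this as collector configuration rather than Python.

```python
# Attribute names from Claude Code's monitoring documentation.
ALLOWED_KEYS = {"user_prompt_length", "interaction.sequence"}


def keep_operational(attributes: dict) -> dict:
    """Return a copy holding only allowlisted attributes."""
    return {key: value for key, value in attributes.items() if key in ALLOWED_KEYS}


# Sample values, for illustration only.
raw = {
    "user_prompt": "Draft the memo",
    "user_prompt_length": 14,
    "interaction.sequence": 1,
}
print(keep_operational(raw))  # {'user_prompt_length': 14, 'interaction.sequence': 1}
```

An allowlist drops any attribute you haven’t approved, so a new content-bearing field stays out until someone reviews it. A blocklist would let it through.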
Retention: how long content is kept
Retention is how long conversation content is kept before deletion. Left at the default, content is kept indefinitely until you or your members delete it. If you set a custom retention window instead, content is deleted automatically on your schedule: the clock runs from a chat’s last message and from a project’s last update, and for a chat kept inside a project, the project’s window applies instead of the chat’s. The shortest custom window is 30 days. This setting has no zero-retention option.
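To see how the clock plays out, here is a minimal sketch of these rules. It assumes that “the project’s window applies” means the clock starts at the project’s last update, and it counts whole days; the function name, parameters, and dates are hypothetical.

```python
from datetime import date, timedelta
from typing import Optional

MIN_WINDOW_DAYS = 30  # shortest custom window; there is no zero-retention option


# Hypothetical helper, not a product API.
def deletion_date(
    window_days: Optional[int],
    last_message: date,
    project_updated: Optional[date] = None,
) -> Optional[date]:
    """Return when a chat ages out, or None under the default (kept indefinitely)."""
    if window_days is None:
        return None
    if window_days < MIN_WINDOW_DAYS:
        raise ValueError(f"window must be at least {MIN_WINDOW_DAYS} days")
    # Assumption: a chat inside a project uses the project's last update as its clock.
    clock_start = project_updated if project_updated is not None else last_message
    return clock_start + timedelta(days=window_days)


print(deletion_date(90, date(2025, 1, 10)))                    # 2025-04-10
print(deletion_date(90, date(2025, 1, 10), date(2025, 3, 1)))  # 2025-05-30
print(deletion_date(None, date(2025, 1, 10)))                  # None
```

Under that reading, the same chat lasts longer inside a project that is still being updated than it would on its own.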
Data reached through the Compliance API follows its own retention model:
- Activity feed and remote session transcripts (sessions run on Anthropic’s servers, not on a member’s machine): six years regardless of the window you set.
- Local session transcripts from Cowork and Claude Code: your custom window when you set a finite one, or six years when you don’t.
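So a short window limits what members keep and how long local session transcripts last, but it does not shorten the activity feed or remote session transcripts in the compliance record.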
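The two Compliance API retention rules can be sketched as a small function, which makes it easier to see which data your window controls. The function and the data-kind labels are hypothetical names for this example.

```python
from typing import Optional


# Hypothetical helper; the kind labels are illustrative, not API values.
def compliance_retention(kind: str, window_days: Optional[int]) -> str:
    """Describe how long this kind of data stays reachable. None means no custom window."""
    if kind in ("activity_feed", "remote_transcript"):
        return "6 years"  # fixed, whatever window is set
    if kind == "local_transcript":
        return "6 years" if window_days is None else f"{window_days} days"
    raise ValueError(f"unknown kind: {kind}")


print(compliance_retention("activity_feed", 30))       # 6 years
print(compliance_retention("local_transcript", 30))    # 30 days
print(compliance_retention("local_transcript", None))  # 6 years
```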
Retention is an organization-wide setting. Choose it against the data-governance policy your company already has for this class of content, and get the number approved by that policy’s owner before you set it. If a regulated function needs a shorter window than the rest of your organization would like, everyone gets the shorter window, so tell the affected teams about that trade-off.
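Because one number applies to everyone, the tightest requirement sets the window. A minimal sketch, assuming each regulated function states its requirement as a maximum number of days; the function, team names, and day counts are hypothetical.

```python
MIN_WINDOW_DAYS = 30  # shortest custom window


# Hypothetical helper. Assumption: requirements are expressed as maximum days kept.
def org_window(required_max: dict[str, int], preferred: dict[str, int]) -> tuple[int, list[str]]:
    """Return the organization-wide window and the teams that wanted a longer one."""
    window = min(required_max.values())
    if window < MIN_WINDOW_DAYS:
        raise ValueError("no custom window is short enough; escalate to the policy owner")
    affected = sorted(team for team, days in preferred.items() if days > window)
    return window, affected


# Illustrative teams and numbers only.
result = org_window({"payments": 90}, {"payments": 90, "engineering": 365, "sales": 180})
print(result)  # (90, ['engineering', 'sales'])
```

The second value is the list of teams to brief before the setting changes.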
One proposal to bring to that conversation is inference hooks. Every prompt from Claude chat, Cowork, and Claude Code goes to a server operated by your security team or their vendor, which returns an allow-or-deny decision before Claude answers. Content that shouldn’t reach Claude at all is then blocked at the door rather than governed by retention after the fact. The help center’s Inference hooks overview covers what they are and who can turn them on.
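The core of such a server is a function that takes a prompt and returns allow or deny. The sketch below is only an illustration: the `handle` function and the single regular-expression rule are hypothetical, and the HTTP layer and the request and response format are left out.

```python
import re

# Hypothetical rule set: one pattern for 16 digits with optional spaces or dashes.
BLOCKED = {"card_number": re.compile(r"\b(?:\d[ -]?){15}\d\b")}


def handle(prompt: object) -> tuple[str, str]:
    """Return an allow-or-deny decision and the reason for it."""
    if not isinstance(prompt, str):
        # Fail closed: a request that cannot be inspected is denied.
        return ("deny", "unreadable request")
    for name, pattern in BLOCKED.items():
        if pattern.search(prompt):
            return ("deny", name)
    return ("allow", "")


print(handle("Summarize the Q3 plan"))       # ('allow', '')
print(handle("Refund 4111 1111 1111 1111"))  # ('deny', 'card_number')
```

Denying unreadable requests is a design choice for your security team: it protects content at the cost of blocking members when something upstream breaks.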
Pluto’s visibility
Pluto’s Primary Owner enabled the Compliance API before general rollout and routed it into the security review Pluto already runs, so a named reviewer reads it as part of an existing process. Cowork and Claude Code sessions fall under the Compliance API’s coverage, and their operational telemetry exports to the observability stack that Platform already runs. And because Payments & Trust required a shorter window than the other units would have chosen, the risk owner set the organization-wide retention to that shorter number.
1 · Your decision
What retention window do you set, and is the Compliance API on and routed to a reviewer?
2 · The choices you can make
| The choice | When you’d choose it | What it means and the impact it has |
|---|---|---|
| Match your existing data policy, Compliance API on | The default. You have a data-governance policy for this class of content and a security/compliance review process a named reviewer already runs. | Retention set to whatever your data-governance policy already says for this class of content. Compliance API on and routed to the review you already run. |
| Regulated posture, Compliance API expected | You handle regulated data. | Compliance API moves from optional to expected. The retention window is typically set organization-wide against your regulatory and contractual obligations rather than your general data policy. That call sits with your risk owner. The whole organization gets the regulated group’s number. |
| Compliance API off, condition documented | No review process exists and none is planned. | Leave the Compliance API off for now and write down the condition that turns it on. Note that until it’s on, questions about that period have no content record to draw on. |
If part of your company’s data must be fully separated from the rest, that isn’t a retention setting: it’s the separate-organization question from Lesson 4, so route it back there rather than trying to solve it here.
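The choices above can be read as an ordered set of checks. This sketch assumes an order the table doesn’t state (separation first, then regulated data, then review status) and adds a case for a review process that is planned but not yet running; the function and its inputs are hypothetical.

```python
# Hypothetical decision aid. The order of the checks is an assumption.
def recommend(needs_separation: bool, regulated: bool, review: str) -> str:
    """review is one of 'running', 'planned', or 'none'."""
    if needs_separation:
        return "not a retention setting: route back to Lesson 4"
    if regulated:
        return "regulated posture, Compliance API expected"
    if review == "running":
        return "match existing data policy, Compliance API on"
    if review == "none":
        return "Compliance API off, condition documented"
    if review == "planned":
        # Assumption: the table has no row for this case, so raise it early.
        return "flag before rollout: review process still being built"
    raise ValueError(f"unknown review status: {review}")


print(recommend(False, False, "running"))  # match existing data policy, Compliance API on
print(recommend(False, True, "none"))      # regulated posture, Compliance API expected
```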
3 · If you change this later
The Compliance API and OpenTelemetry are toggles and destinations you can change any time. Retention is different in kind: the setting moves freely, but the content it deletes doesn’t come back. Shortening the window later erases history your members had built up under the old one. So agree on the window once, before members accumulate work under a number you’ll want to change.
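If someone does propose a shorter window, it may help to estimate what would age out before anyone changes the setting. A minimal sketch, assuming you can list each chat or project with its last-activity date; the function, item names, and dates are hypothetical.

```python
from datetime import date, timedelta


# Hypothetical preview helper; it only reports and deletes nothing.
def would_expire(last_activity: dict[str, date], window_days: int, today: date) -> list[str]:
    """List items whose last activity is older than window_days."""
    cutoff = today - timedelta(days=window_days)
    return sorted(name for name, last in last_activity.items() if last < cutoff)


# Illustrative data only.
history = {
    "q1-planning": date(2025, 2, 14),
    "vendor-review": date(2025, 3, 31),
    "onboarding-notes": date(2025, 5, 20),
}
print(would_expire(history, 365, date(2025, 6, 30)))  # []
print(would_expire(history, 90, date(2025, 6, 30)))   # ['q1-planning', 'vendor-review']
```

Setting the window back to 365 days afterward would not restore those two items once they were deleted.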
Set up resources
When you’ve made the call, retention and the Compliance API are set in Organization settings, and the Primary Owner turns the Compliance API on.
- Configure custom data retention controls for Enterprise plans: setting your organization-wide retention window.
- Access the Compliance API: enabling the record and routing it into the review you already run.
- Access audit logs: the record of admin and member actions, which you pull through the Compliance API alongside the conversation record.
- View usage analytics for Team and Enterprise plans: reading adoption signals (Lesson 12).
- Monitor Claude Cowork activity with OpenTelemetry: Cowork’s export, which includes prompt content by default.
- Monitoring: enabling and configuring OpenTelemetry export for Claude Code.
- Inference hooks overview: proposing a pre-answer allow-or-deny gate for content that shouldn’t reach Claude at all.
- Get started with Claude Compliance API integrations: the CASB, DLP, eDiscovery, and SIEM integrations vendors have built on the Compliance API.
Lesson activity
This is one of the two decisions that usually escalates, so the companion section doubles as the brief you hand the visibility owner from Lesson 2. The risk lead makes the call for this one. Assemble it in four parts:
- The three pieces (conversation content, operational telemetry, retention), the process at your company each one plugs into, and the person who owns that process. Any piece with no existing process is one where you’d be building a review process from scratch. Flag it before rollout, because those take the longest to stand up.
- Your recommended retention window and the existing policy it matches.
- Your Compliance API recommendation, with the name of whoever would read it.
- Where telemetry lands.
What to bring your visibility owner: the three pieces, your retention recommendation, your Compliance API recommendation and who would read it, and where telemetry lands. Hand the brief to the owner you named in Lesson 2, and record their call when it comes back.
→ Record this in the work-along companion, section Lesson 11.
What’s next
You can now prove what happened. Whether the rollout is working is a different question with a different answer: the adoption signals your analytics report, read against the rollout objective you set in Lesson 1. The next lesson shows you how to read them, where they can mislead you, and how to set the pace goal that gives your objective a timeline.