In this lesson

By the end, you’ll be able to:
  • Explain what a group is and how nearly every later control attaches to groups rather than to individual members
  • Predict what a member gets when they belong to two groups, and restrict capabilities deliberately
  • Choose the pattern your groups will follow, and know what it costs to change the mapping once members are working with Claude

This is still the first of the five decisions, Structure & Identity. You’ve set the organization boundary. Now you can move on to what goes inside it: your groups, which nearly every later decision attaches to, and the roles they carry.

Groups are the unit nearly every control attaches to

Everything else in this module follows from what a group is and what it carries.

  1. A group is a named set of members.

    Your identity provider already sorts your members into groups, and Claude reads those groups automatically from the SCIM sync. You may have anywhere from hundreds to tens of thousands of members, so configuring one member at a time doesn’t scale. Groups let you configure capabilities for many members at once.

  2. One group structure spans every surface your contract covers.

    You build a single group structure, not one per surface (e.g., Cowork or Claude Code). The role you attach to a group applies across each of Claude’s surfaces, so what that role grants in one product doesn’t have to be remade for the next.

  3. Almost every setting in the four decisions ahead attaches to a group.

    Nearly everything you configure, you configure for a group; a handful of settings are organization-wide ceilings instead, and the lessons flag those where they come up.

If you later want to scope a control to a specific subset (“just these three members,” “everyone except contractors”), that is usually a sign your organization needs another group.

How RBAC works: members, groups, roles

Claude Enterprise uses role-based access control (RBAC), which has three parts:

  • Members: your people.
  • Groups: named sets of members, synced from your identity provider (IdP) over SCIM or, if you don’t sync, created by hand in Organization settings.
  • Roles: sets of permissions you attach to a group. Every member on a custom role gets what the roles on their groups grant.

You set access by role, not member by member. To see what a member can do, review the roles on their groups. Change a role, and access changes at once for every member of the groups that carry it.
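
The member, group, and role chain can be sketched in a few lines. This is a minimal illustration, not Claude’s API or data model: the member, group, role, and permission names and the helpers `roles_for` and `can` are all hypothetical, and it assumes one role per group with every member on a custom role.

```python
# Hypothetical data model and names, for illustration only.
group_members = {
    "marketing": {"ana", "ben"},
    "engineering": {"chen"},
}
# Assumption: each group carries exactly one role.
group_role = {"marketing": "standard", "engineering": "builder"}
role_permissions = {
    "standard": {"cowork"},
    "builder": {"cowork", "claude_code"},
}


def roles_for(member: str) -> set[str]:
    """Return the roles attached to the groups this member belongs to."""
    return {
        group_role[group]
        for group, members in group_members.items()
        if member in members
    }


def can(member: str, permission: str) -> bool:
    """True if any of the member's roles grants the permission."""
    return any(permission in role_permissions[role] for role in roles_for(member))


print(can("ana", "claude_code"), can("ben", "claude_code"))  # False False

# One edit to the role; no member record is touched.
role_permissions["standard"].add("claude_code")
print(can("ana", "claude_code"), can("ben", "claude_code"))  # True True
```

No permission is stored against a member in this sketch, which is why a single edit to the role reaches everyone in the group.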

There are three kinds of roles:

  • Admin roles (Primary Owner, Owner, Admin): who can take admin actions, such as inviting members, editing caps, and viewing billing (the last two require Owner or above). An Admin can manage members but not billing; an Owner can take every admin action except granting or removing the Primary Owner role; the Primary Owner can take all of these actions.
  • User roles (User): what members can do in Claude, including capabilities, model access, and which tools Claude may use on their behalf. Most of this course scopes these through custom roles (see below).
  • Custom roles: a permission set you define when the built-in roles don’t fit. It can carry admin or user permissions.
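
The three built-in admin roles read as a ladder in which each step includes the one below it. Here is a rough sketch covering only the actions named in this lesson; the action identifiers, the numeric ranks, and the `may` helper are hypothetical, and custom admin roles are left out.

```python
from enum import IntEnum


class AdminRole(IntEnum):
    # Hypothetical ranks: a higher value includes the lower values' actions.
    ADMIN = 1
    OWNER = 2
    PRIMARY_OWNER = 3


# Hypothetical action names mapped to the lowest role allowed to perform them.
MINIMUM_ROLE = {
    "invite_members": AdminRole.ADMIN,
    "edit_caps": AdminRole.OWNER,
    "view_billing": AdminRole.OWNER,
    "grant_primary_owner": AdminRole.PRIMARY_OWNER,
    "remove_primary_owner": AdminRole.PRIMARY_OWNER,
}


def may(role: AdminRole, action: str) -> bool:
    """True if the role ranks at or above the action's minimum role."""
    return role >= MINIMUM_ROLE[action]


print(may(AdminRole.ADMIN, "invite_members"))       # True
print(may(AdminRole.ADMIN, "view_billing"))         # False
print(may(AdminRole.OWNER, "grant_primary_owner"))  # False
```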

A custom role sets four kinds of access, each of which can differ from the organization-wide default:

  • Capabilities: which features are on, for example Claude Code and Cowork.
  • Model access: which Claude models the group can use.
  • Connector permissions: which connectors the group reaches, and whether it can write through them.
  • Admin permissions: for a custom admin role, which admin actions it may perform.

These settings take effect only for members on a custom role; members on a built-in role keep every surface, model, and connector that is enabled organization-wide. Setting the role to Custom, by hand or through your IdP role mapping, is part of this lesson’s hand-off.
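
A small sketch of why the Custom setting matters: the same restricted permission set does nothing for a member who is still on a built-in role. The `Access` type, the model and connector names, and `effective_access` are hypothetical, and the sketch leaves out admin permissions and organization-wide ceilings.

```python
from dataclasses import dataclass


@dataclass(frozen=True)
class Access:
    # Hypothetical shape; admin permissions are omitted for brevity.
    capabilities: frozenset[str]
    models: frozenset[str]
    connectors: frozenset[str]


# Hypothetical values for everything enabled organization-wide.
ORG_WIDE = Access(
    capabilities=frozenset({"claude_code", "cowork"}),
    models=frozenset({"model-a", "model-b"}),
    connectors=frozenset({"wiki", "ledger"}),
)

# Hypothetical custom role that grants a narrower set.
RESTRICTED = Access(
    capabilities=frozenset({"claude_code"}),
    models=frozenset({"model-a"}),
    connectors=frozenset({"wiki"}),
)


def effective_access(on_custom_role: bool, custom: Access, org_wide: Access) -> Access:
    """Use the custom settings only when the member is on a custom role."""
    return custom if on_custom_role else org_wide


print("ledger" in effective_access(True, RESTRICTED, ORG_WIDE).connectors)   # False
print("ledger" in effective_access(False, RESTRICTED, ORG_WIDE).connectors)  # True
```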

When a member belongs to more than one group, their permissions are the union of every group’s role. If any group grants a capability, the member has it, and a narrower group cannot remove what a broader one grants. To hold a tighter boundary, put those members in their own group with its own role, and keep them out of the broad group that carries the sensitive permission.
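
One way to write the union rule down, using notation introduced here only for illustration: let G(m) be the groups member m belongs to, R(g) the permissions granted by group g’s role, and P(m) what the member ends up with.

$$
P(m) = \bigcup_{g \in G(m)} R(g)
$$

$$
G(m) \subseteq G(m') \;\Rightarrow\; P(m) \subseteq P(m')
$$

The second line follows from the first: adding a group can only keep or grow the permission set. To take a permission away, you have to remove the member from every group whose role grants it, or remove the permission from those roles.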

Pluto’s groups

Pluto’s group structure follows the hybrid pattern. It mirrors the organization chart, with one group per business unit plus a cross-unit Engineering group, everywhere except Payments & Trust, whose engineers would otherwise inherit Engineering’s broad connector access through the union. So Pluto added a dedicated payments-eng group with its own role. Its payments engineers sit there rather than in the broad Engineering group, so they get only the permissions they need.
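
A minimal sketch of Pluto’s carve-out under the union rule, comparing an engineer placed in both groups with one placed only in payments-eng. The two group names come from Pluto’s structure; the permission names and the `effective_permissions` helper are hypothetical.

```python
# Hypothetical permission names; only the group names come from the lesson.
GROUP_GRANTS = {
    "engineering": {"claude_code", "connector_read", "connector_write"},
    "payments-eng": {"connector_read"},
}


def effective_permissions(groups: list[str]) -> set[str]:
    """Return the union of what each group's role grants."""
    return set().union(*(GROUP_GRANTS[group] for group in groups))


# In both groups: the narrow role cannot remove what the broad role grants.
both = effective_permissions(["engineering", "payments-eng"])
print("connector_write" in both)  # True

# In the dedicated group only: the boundary holds.
carved_out = effective_permissions(["payments-eng"])
print("connector_write" in carved_out)  # False
```

Creating payments-eng is therefore only half of the fix; the boundary depends on keeping its members out of Engineering.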

The interactive widget below puts one member in two of Pluto’s groups and shows what she actually gets under the union rule.

1 · Your decision

Which group pattern do your controls attach to: what are your groups, and which of the later controls (surfaces, connectors, governance, caps) does each carry?

2 · The choices you can make

| The choice | When you’d choose it | What it means and the impact it has |
| --- | --- | --- |
| Mirror your company’s org chart | Controls only need to vary by department rather than by risk. The shape typically already exists in your identity provider. | One Claude group per department or team. All later controls land on department lines. A risk boundary that cuts across departments has no group to attach to until you add one. |
| Tier by risk | A regulated function needs at least one control (usually connectors, governance, or visibility) tighter than its parent department: a boundary department groups alone can’t express. | A small number of groups that cut across departments by how sensitive the work is. Controls attach by sensitivity rather than department, so an everyday control that varies by department has no group shaped for it. |
| Hybrid approach | Everyday controls fit the department shape, but a boundary doesn’t fit inside any department. Companies that need a risk boundary typically end up here. | Department groups for the everyday controls, plus a dedicated group carved out where the boundary sits. Each control lands on a group shaped for it; just keep the carved-out members out of the broad group, since the union rule can’t take a permission away. |

3 · If you change this later

The group structure itself is low stakes to change. You can add a group, rename one, or change the role attached to it. The mapping is what to treat with care: the rule that membership in an IdP group grants a role in Claude. Once a mapping is live, changing it changes access for every member it covers, and reversing it means a second mass change, not a simple undo.
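
Before changing a live mapping, it can help to count who the change reaches. This is a rough sketch, assuming you can export IdP group membership and that each IdP group maps to one role; the group, role, and member names and both helper functions are hypothetical.

```python
# Hypothetical export of IdP group membership.
idp_groups = {
    "idp-eng": {"ana", "ben", "chen"},
    "idp-payments": {"dee"},
}

# Assumption: each IdP group maps to exactly one role in Claude.
live = {"idp-eng": "builder", "idp-payments": "restricted"}
proposed = {"idp-eng": "restricted", "idp-payments": "restricted"}


def roles_by_member(mapping: dict[str, str]) -> dict[str, set[str]]:
    """Apply a mapping and collect the roles each member would hold."""
    result: dict[str, set[str]] = {}
    for idp_group, role in mapping.items():
        for member in idp_groups[idp_group]:
            result.setdefault(member, set()).add(role)
    return result


def affected_members(old: dict[str, str], new: dict[str, str]) -> set[str]:
    """Return the members whose set of roles differs between two mappings."""
    before, after = roles_by_member(old), roles_by_member(new)
    return {
        member
        for member in before.keys() | after.keys()
        if before.get(member, set()) != after.get(member, set())
    }


print(sorted(affected_members(live, proposed)))  # ['ana', 'ben', 'chen']
print(sorted(affected_members(proposed, live)))  # ['ana', 'ben', 'chen']
```

Changing one entry in the mapping moves everyone in that IdP group, and switching it back moves the same people a second time.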

Set up resources

Once you’ve made the call, set up groups and their role assignments in Organization settings; membership itself syncs from your identity provider.

Lesson activity

Sketch your groups against the union rule: list each group and what its role grants, then name the members or functions that must be tightly bounded and the dedicated group that bounds them. If you have a regulated function, confirm its members are correctly restricted.
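
If your sketch has more than a few groups, the check can be scripted. A minimal version, assuming the dedicated group’s role defines the most its members should hold; the group, member, and permission names and the `leaks` helper are hypothetical placeholders for your own.

```python
# Hypothetical sketch: what each group's role grants, and who is in each group.
grants = {
    "broad": {"claude_code", "connector_write"},
    "regulated": {"claude_code"},
}
members = {
    "broad": {"ana", "eli"},
    "regulated": {"dee", "eli"},
}


def leaks(bounded_group: str) -> dict[str, set[str]]:
    """Map each bounded member to permissions gained beyond the group's role."""
    allowed = grants[bounded_group]
    found = {}
    for member in members[bounded_group]:
        # Union of grants across every group the member belongs to.
        effective = set().union(
            *(grants[group] for group, names in members.items() if member in names)
        )
        extra = effective - allowed
        if extra:
            found[member] = extra
    return found


print(leaks("regulated"))  # {'eli': {'connector_write'}}
```

An empty result means the boundary holds in your sketch; any name in the result belongs to another group that grants more than the dedicated role.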

What to bring to your identity team: the pattern you chose, the rule that turns your IdP groups into Claude groups (plus any exceptions), any group whose role differs from your standard custom role, and which IdP group maps to the Custom role. If provisioning isn’t yours to run, this is the brief you hand them.

→ Record this in the work-along companion, section Lesson 5.

Downloads

  • Work-along companion (Word)

    The editable Word version of the rollout plan you fill in lesson by lesson.

  • Work-along companion (PDF)

    The same rollout plan as a fillable PDF.

What’s next

The next lesson covers which Claude surfaces you’ll grant to each group, how to phase that access, and how the model defaults, organization-wide and per role, decide what each group runs on.